A conversation with Dario Amodei & Daniela Amodei, moderated by Ami Vora.
Keynotes, demos, and conversations with the teams behind Claude. Recorded at Code w/ Claude 2026 San Francisco and ready to replay.