In 45 minutes, you'll set up Claude Code on Amazon Bedrock, teach it your team's conventions with CLAUDE.md, and turn your everyday workflows into reusable agent skills. You'll leave with a working agentic development environment on Bedrock, tuned to your team.

Keynotes, demos, and conversations with the teams behind Claude. Recorded at Code w/ Claude 2026 San Francisco and ready to replay.