The mechanics that separate basic Claude Code use from real leverage: writing CLAUDE.md well, wiring in tools with MCP, packaging team knowledge as skills, and using auto mode safely.

Keynotes, demos, and conversations with the teams behind Claude. Recorded at Code w/ Claude 2026 San Francisco and ready to replay.