Routines turn Claude Code into a proactive teammate that reads your repo and opens a PR before you've opened your laptop. You'll see one built end to end and learn the trigger, context, and steering decisions behind any routine. You'll leave one /schedule command away from your first.

Keynotes, demos, and conversations with the teams behind Claude. Recorded at Code w/ Claude 2026 San Francisco and ready to replay.