A hands-on build session for Claude Managed Agents. You'll build and deploy a production-ready agent from scratch, then debug and monitor it live in the developer console.

Keynotes, demos, and conversations with the teams behind Claude. Recorded at Code w/ Claude 2026 San Francisco and ready to replay.