Three of Europe's fastest-scaling tech companies made three different bets on Claude. Delivery Hero built an autonomous agent that now merges 100+ PRs a day, Doctolib governs Claude Code across its entire healthcare engineering org, and monday.com ships Claude inside its product to users who've never written code. Hear what they built, where it broke, and how they stay ahead of a model that changes every few months.

Keynotes, demos, and conversations with the teams behind Claude. Recorded at Code w/ Claude 2026 San Francisco and ready to replay.