Man Group has trading signals in production right now, running real capital, that were researched, backtested, and proposed by AI. Tushara Fernando shares what made that possible inside a regulated investment firm: a governed skills framework and a core data layer that taught Claude Code how Man Group's quants have worked for decades. The approach now spans ~750 developers and quants and 100+ skills. Walk away with the governance model that lets compliance say yes to AI on your most load-bearing workflows.

Keynotes, demos, and conversations with the teams behind Claude. Recorded at Code w/ Claude 2026 San Francisco and ready to replay.