A live build from zero to deployed in thirty minutes. We'll build a feedback app spanning five roles and the full software lifecycle, using Claude and Google Cloud alongside subagents, MCP servers, and custom skills. You can test the finished app at the end of the session.

Keynotes, demos, and conversations with the teams behind Claude. Recorded at Code w/ Claude 2026 San Francisco and ready to replay.