At Spotify, 96% of engineers now code with AI and PR frequency is up 60%, so the constraint has moved from writing code to orchestrating it. Niklas Gustavsson, Chief Architect & VP of Engineering, shares how Spotify built Honk, a background coding agent running on the Agent SDK, and plugged it into its Fleetshift migration platform and Backstage software catalog. Along the way, Spotify learned that the same standardization that makes teams effective also makes agents effective. Walk away knowing Spotify's bets on developer experience for agents, and why firmer guardrails are accelerators, not constraints.

Keynotes, demos, and conversations with the teams behind Claude. Recorded at Code w/ Claude 2026 San Francisco and ready to replay.