Claude Design lets you describe what you want in plain language and get production-quality output. Learn how a small team built a design tool that ships work in your brand, from prompt to production.

Keynotes, demos, and conversations with the teams behind Claude. Recorded at Code w/ Claude 2026 San Francisco and ready to replay.