Head-to-head agent build-off on a shared game harness. Build an agent, submit runs, and watch as scores and a live game feed stream to the leaderboard on the big screen. Can you build the top-performing agent in the room?

Keynotes, demos, and conversations with the teams behind Claude. Recorded at Code w/ Claude 2026 San Francisco and ready to replay.