Every time you close a session, your agent loses everything it learned. In this workshop, you'll wire persistent memory into a Claude agent, then use Dreaming to batch-consolidate past transcripts into structured recall. By the end of the 45 minutes, you'll have an agent that remembers across sessions, and you'll know how to set up the same thing for your own agents.

Keynotes, demos, and conversations with the teams behind Claude. Recorded at Code w/ Claude 2026 San Francisco and ready to replay.