Omni built the best agentic harness for analytics, tailored for and powered by Claude models, with 99% of the platform's code written using Claude Code. Cofounder & CTO Chris Merrick shows how the team architects its multi-agent system, designs and sizes its tools, and evaluates effectiveness.

Keynotes, demos, and conversations with the teams behind Claude. Recorded at Code w/ Claude 2026 San Francisco and ready to replay.