Keynotes, demos, and conversations with the teams behind Claude. Recorded at Code w/ Claude 2026 San Francisco and ready to replay.