A rubric-driven, replayable eval system, built from real user projects, delivers quality, cost, latency, error, and token signals in under 6 hours per model change. It evolved into a development flywheel powered by signals of real user dissatisfaction.
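
One way to picture the loop is the minimal sketch here, which replays frozen user projects against an agent, scores each output with a rubric, and feeds dissatisfied sessions back into the suite. It is not the system from the session: every name (Case, Run, replay, add_dissatisfied, stub_agent), the pass/fail rubric checks, the choice to score errored runs as zero, and all numbers are hypothetical assumptions for illustration.

```python
from dataclasses import dataclass
from statistics import mean
from typing import Callable


@dataclass(frozen=True)
class Case:
    """Hypothetical frozen snapshot of one user project, so it can be replayed."""
    project_id: str
    prompt: str


@dataclass(frozen=True)
class Run:
    """Hypothetical record of one agent run and its measurements."""
    output: str
    cost_usd: float
    latency_s: float
    tokens: int
    errored: bool = False


# Assumption: a rubric is a set of named pass/fail checks on the output text.
Rubric = dict[str, Callable[[str], bool]]


def replay(cases: list[Case], agent: Callable[[Case], Run],
           rubric: Rubric) -> dict[str, float]:
    """Run every case and average the five signals across the suite."""
    runs = [agent(case) for case in cases]

    def score(run: Run) -> float:
        # Assumption: an errored run earns zero quality.
        if run.errored:
            return 0.0
        passed = sum(1 for check in rubric.values() if check(run.output))
        return passed / len(rubric)

    return {
        "quality": mean(score(r) for r in runs),
        "cost_usd": mean(r.cost_usd for r in runs),
        "latency_s": mean(r.latency_s for r in runs),
        "error_rate": sum(1 for r in runs if r.errored) / len(runs),
        "tokens": mean(r.tokens for r in runs),
    }


def add_dissatisfied(cases: list[Case],
                     feedback: list[tuple[Case, bool]]) -> list[Case]:
    """Flywheel step: append projects users were unhappy with, skipping known ids."""
    seen = {case.project_id for case in cases}
    grown = list(cases)
    for case, unhappy in feedback:
        if unhappy and case.project_id not in seen:
            seen.add(case.project_id)
            grown.append(case)
    return grown


def stub_agent(case: Case) -> Run:
    # Hypothetical stand-in for a slide-generation agent; numbers are placeholders.
    return Run(f"# {case.prompt}\n- key point", 0.02, 1.5, 100)


rubric: Rubric = {
    "has_title": lambda out: out.startswith("# "),
    "is_concise": lambda out: len(out.splitlines()) <= 10,
}
suite = add_dissatisfied(
    [Case("p1", "Quarterly review")],
    [(Case("p2", "Launch plan"), True), (Case("p3", "Roadmap"), False)],
)
report = replay(suite, stub_agent, rubric)
print(report)
```

Because the cases are frozen, two model versions can be replayed on identical inputs and their reports compared signal by signal.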

Keynotes, demos, and conversations with the teams behind Claude. Recorded at Code w/ Claude 2026 San Francisco and ready to replay.

Evals for taste: Hill-climbing a slide-generation agent | Session | Code w/ Claude 2026