Using Claude Cowork to optimize high-stakes workflows and fight financial crime. Topics include in-house Model Context Protocol (MCP) servers, MCP gateways, evals, and deploying critical workflows to production for analyst teams.

Keynotes, demos, and conversations with the teams behind Claude. Recorded at Code w/ Claude 2026 San Francisco and ready to replay.

Fighting financial crime with Claude Cowork | Session | Code w/ Claude 2026