Zero to shipped: getting Claude to produce coherent multi-character narratives with interlocking clues, building a generation pipeline for print-ready PDF kits, and automating cross-border VAT compliance with a Claude Code agent.

Keynotes, demos, and conversations with the teams behind Claude. Recorded at Code w/ Claude 2026 San Francisco and ready to replay.