Extending Claude Code's capabilities to create marketing assets and documentation. A council of Claude Code instances working together.

Keynotes, demos, and conversations with the teams behind Claude. Recorded at Code w/ Claude 2026 San Francisco and ready to replay.