Claude solved execution, but shipping agents into a specialized professional workflow like content marketing surfaces two harder problems: making agents fit the workflow marketers already run, and engineering a harness that clears the enterprise quality bar. Claude Managed Agents and the Claude Agent SDK let us iterate fast enough to hit that bar. This talk shares the opinionated lessons we learned from building AirOps Next (Quill, Playbooks, Inbox) on top of them.

Keynotes, demos, and conversations with the teams behind Claude. Recorded at Code w/ Claude 2026 San Francisco and ready to replay.

How AirOps chases friction to build AI products with Claude | Session | Code w/ Claude 2026