At Metaview, we help recruiters sift through thousands of resumes a day. Most evaluation systems fix their criteria upfront and have to be rebuilt every time preferences change. We built one that learns from every decision recruiters make and evolves with their preferences.

Keynotes, demos, and conversations with the teams behind Claude. Recorded at Code w/ Claude 2026 San Francisco and ready to replay.