See how Anthropic engineers actually use Claude Code day to day. You'll configure a real repo the way we do internally, with project context files, custom commands, hooks, and subagents. Then you'll run the same task twice, once on a stock setup and once on your tuned one, and see the difference for yourself.

Keynotes, demos, and conversations with the teams behind Claude. Recorded at Code w/ Claude 2026 San Francisco and ready to replay.