Zero employees, working from Estonia. Shipping a macOS gesture-to-MIDI app, Eurorack modules, a remote synthesiser platform, and a collaborative music machine. Claude used across C++, Swift, Elixir, PCB design, and go-to-market work. Awarded the hackathon's Creative Exploration prize.

Keynotes, demos, and conversations with the teams behind Claude. Recorded at Code w/ Claude 2026 San Francisco and ready to replay.