The system design of an unconventionally built agentic research assistant: one component outputs a plan in a custom Turing-incomplete programming language, another interprets that plan, and a quiver of models executes the concrete tasks. The architectural choices are framed as concrete instantiations of company values.
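
A minimal sketch of the planner, interpreter, and model-quiver split, assuming a toy plan language. The abstract does not specify the actual language, so the syntax, the `lit`/`ref`/`each` modes, the task names, and every function here are hypothetical, and plain Python stubs stand in for the planner and the models.

```python
import shlex
from typing import Any, Callable

# Hypothetical quiver: each task name maps to a stub standing in for a model.
QUIVER: dict[str, Callable[[Any], Any]] = {
    "search": lambda query: [f"{query} #{i}" for i in (1, 2)],
    "summarize": lambda doc: f"summary({doc})",
    "synthesize": lambda notes: "; ".join(notes),
}

# Assumed syntax, one step per line: <target> = <task> <mode> <arg>
#   lit:  pass arg as literal text
#   ref:  pass the value of an earlier target
#   each: apply the task to every item of an earlier target
Step = tuple[str, str, str, str]


def make_plan(question: str) -> str:
    """Hypothetical planner: returns a fixed plan where a model would write one."""
    text = " ".join(question.split())  # keep the literal on a single line
    return "\n".join([
        f"papers = search lit {shlex.quote(text)}",
        "notes = summarize each papers",
        "report = synthesize ref notes",
    ])


def parse(source: str) -> list[Step]:
    """Validate the whole plan before any task runs."""
    steps: list[Step] = []
    defined: set[str] = set()
    for line in source.splitlines():
        tokens = shlex.split(line)
        if len(tokens) != 5 or tokens[1] != "=":
            raise ValueError(f"malformed step: {line}")
        target, _, task, mode, arg = tokens
        if task not in QUIVER or mode not in ("lit", "ref", "each"):
            raise ValueError(f"unknown task or mode: {line}")
        if mode != "lit" and arg not in defined:
            raise ValueError(f"undefined reference: {arg}")
        if target in defined:
            raise ValueError(f"reassignment of {target}")
        defined.add(target)
        steps.append((target, task, mode, arg))
    return steps


def interpret(steps: list[Step]) -> dict[str, Any]:
    """Run each step once, in order, dispatching the work to the quiver."""
    env: dict[str, Any] = {}
    for target, task, mode, arg in steps:
        model = QUIVER[task]
        if mode == "lit":
            env[target] = model(arg)
        elif mode == "ref":
            env[target] = model(env[arg])
        else:  # "each": bounded iteration over an already computed value
            env[target] = [model(item) for item in env[arg]]
    return env


result = interpret(parse(make_plan("sleep and memory")))
print(result["report"])
# summary(sleep and memory #1); summary(sleep and memory #2)
```

This toy language has no jumps, recursion, or unbounded loops, so a plan terminates as long as each task call returns a finite result. References can only point backward, which lets `parse` reject an unknown task or undefined name before any model is called.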

Keynotes, demos, and conversations with the teams behind Claude. Recorded at Code w/ Claude 2026 San Francisco and ready to replay.