Claude Code at work across every function of two businesses: scoping, proposals, agentic products, security scans, newsletters, market research, and pushing code to production. This session is not a deep dive on one feature but a practical look at Claude as an operating system.

Keynotes, demos, and conversations with the teams behind Claude. Recorded at Code w/ Claude 2026 San Francisco and ready to replay.

Running every layer of two businesses with Claude Code | Session | Code w/ Claude 2026