Build and ship a working incident-investigator agent on Anthropic's Managed Agents platform: define an Agent, an Environment, and a Session, stream events, and wire up custom tools, all in six functions. You'll leave with a running agent, a mental model of the server-side agent loop, and a roadmap to production features such as subagents, vaults, and memory.

Keynotes, demos, and conversations with the teams behind Claude. Recorded at Code w/ Claude 2026 San Francisco and ready to replay.