An agent that improves itself daily by treating its instructions as code: edited, reviewed, and merged like any other PR. Writing skills that teach agents how to think, not what to do. Closing the feedback loop so the team's judgment flows back into the agent automatically.
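
One way to picture "instructions as code" is the minimal sketch below: recurring team feedback becomes a proposed edit to an instruction file, the edit is shown as a diff, and it merges only after approval. It is an illustration under assumptions, not the system from the talk. The names `Proposal`, `propose`, and `merge`, the file name `skill.md`, the `min_count` threshold, and the sample feedback are all hypothetical, and counting identical notes is a simple stand-in for however a real agent would distill feedback.

```python
import difflib
from collections import Counter
from dataclasses import dataclass
from typing import List, Optional


@dataclass
class Proposal:
    """Hypothetical stand-in for a PR against the instruction file."""
    base: str               # instructions the edit was written against
    head: str               # instructions after the edit
    approved: bool = False  # set by a human reviewer

    def diff(self) -> str:
        # "skill.md" is an assumed file name, used only in the diff header.
        return "".join(difflib.unified_diff(
            self.base.splitlines(keepends=True),
            self.head.splitlines(keepends=True),
            fromfile="a/skill.md",
            tofile="b/skill.md",
        ))


def propose(instructions: str, feedback: List[str],
            min_count: int = 2) -> Optional[Proposal]:
    """Turn recurring feedback into a proposed edit (hypothetical helper)."""
    existing = set(instructions.splitlines())
    # Assumption: a note repeated min_count times reflects team judgment.
    counts = Counter(note.strip() for note in feedback)
    new_lines = [f"- {note}" for note, n in counts.items()
                 if n >= min_count and f"- {note}" not in existing]
    if not new_lines:
        return None  # nothing new to learn from this batch
    head = instructions.rstrip("\n") + "\n" + "\n".join(new_lines) + "\n"
    return Proposal(base=instructions, head=head)


def merge(current: str, proposal: Proposal) -> str:
    """Apply a proposal only if it is approved and not stale (hypothetical helper)."""
    if not proposal.approved:
        raise PermissionError("proposal needs review")
    if proposal.base != current:
        raise ValueError("instructions changed; regenerate the proposal")
    return proposal.head


# Hypothetical sample data for one daily cycle.
skill = "# Review skill\n- Ask what the change is for before judging it.\n"
feedback = [
    "Weigh a fix against what it could break.",
    "Weigh a fix against what it could break.",
    "Rename this variable.",  # one-off note, filtered out by min_count
]

pr = propose(skill, feedback)
if pr is not None:
    print(pr.diff())    # what the reviewer reads
    pr.approved = True  # simulate the reviewer signing off
    skill = merge(skill, pr)
```

In this sketch, collecting feedback and drafting the edit can run automatically, while the approval check keeps a person in charge of what the agent actually adopts.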

Keynotes, demos, and conversations with the teams behind Claude. Recorded at Code w/ Claude 2026 San Francisco and ready to replay.