Tried to translate an elaborate Claude Code workgraph into a notepad anyone could use. Learned where over-engineering begins. Came away with a growing belief that less is more.

Keynotes, demos, and conversations with the teams behind Claude. Recorded at Code w/ Claude 2026 San Francisco and ready to replay.