When does logic belong in a tool, a skill, or a subagent? You'll learn the decision framework by doing: inherit a 402-line inventory agent, decompose it live on Claude Managed Agents, and run evals after every change to see which results flip.

Keynotes, demos, and conversations with the teams behind Claude. Recorded at Code w/ Claude 2026 San Francisco and ready to replay.

Tool, skill, or subagent? Decomposing an agent that outgrew its prompt (session, Code w/ Claude 2026)