Three real builds: a SaaS product in 10 days, a multi-city community running on MCP integrations, and an enterprise advisory pipeline. The code was the easy part. The hard part: product judgment, context engineering, and knowing what to build.

Keynotes, demos, and conversations with the teams behind Claude. Recorded at Code w/ Claude 2026 San Francisco and ready to replay.