AI saves lawyers countless hours of research, and it helps developers reason through complex technical systems. Patent law is unique in demanding both at once: researching across millions of documents while comprehending the technical intricacies of novel inventions. The result is a profession undergoing more radical change than any other, and a wealth of engineering problems at the frontier of what’s possible with LLMs.

Keynotes, demos, and conversations with the teams behind Claude. Recorded at Code w/ Claude 2026 San Francisco and ready to replay.

Where code meets court: AI at the legal-technical frontier | Session | Code w/ Claude 2026