Base44 went from one engineer to hypergrowth: it was acquired by Wix, absorbed a wave of new engineers, and then shipped faster than any reasonable hiring plan could support. Claude Code kept the team moving through three different bottlenecks: ramping up new engineers, compressing the experiment-and-validate cycle, and keeping the lights on as the surface area grew. This talk goes deep on the patterns at each phase and on the "elegant simplicity" principle, which kept the architecture intentionally boring so Claude Code could keep up at every step.

Keynotes, demos, and conversations with the teams behind Claude. Recorded at Code w/ Claude 2026 San Francisco and ready to replay.

From one person to 80: Scaling a hypergrowth engineering org with Claude Code | Session | Code w/ Claude 2026