Cut cost, manage context, boost intelligence. In this session, we'll show you how to put our latest platform capabilities to work. Through live demos, you'll see what effective prompt caching looks like; learn to keep context lean for long-running agents with tool search, programmatic tool calling, and compaction; and use the advisor strategy for a cost-effective intelligence boost.

Keynotes, demos, and conversations with the teams behind Claude. Recorded at Code w/ Claude 2026 San Francisco and ready to replay.