Vibecoding a beautiful, working prototype is easier than ever. Running a platform that non-developers use to ship production software is a different engineering problem. Today, software built on Lovable serves 600M+ monthly sessions. In this session, Fabian Hedin, Cofounder and CTO of Lovable, walks through the systems Lovable built to run Claude reliably at consumer scale: the fleet-learning layer that catches coding mistakes, the eval loop that gates every model release, and the work that keeps Lovable itself improving.

Keynotes, demos, and conversations with the teams behind Claude. Recorded at Code w/ Claude 2026 San Francisco and ready to replay.