Building agents used to mean spending development cycles on secure infrastructure, state management, and permissioning, then reworking your agent loops for every model upgrade. Managed Agents, on the Claude Platform, now handles that layer for you. This session covers the fundamentals of building and deploying a production-grade agent at scale. You'll also hear from industry leaders on the future of agentic infrastructure.

Keynotes, demos, and conversations with the teams behind Claude. Recorded at Code w/ Claude 2026 San Francisco and ready to replay.

How to get to production faster with Claude Managed Agents | Session | Code w/ Claude 2026