This session covers how memory and dreaming turn Claude Managed Agents into self-learning systems. It walks through design considerations for memory architectures and explains how dreaming verifies and enriches memory between sessions.

Keynotes, demos, and conversations with the teams behind Claude. Recorded at Code w/ Claude 2026 San Francisco and ready to replay.