When agentic coding goes from an individual tool to an org-wide default, the tool isn't the hard part. Your processes are. Fiona Fung, Leader for Engineering and Product for Claude Code and Cowork, walks through how the bottlenecks changed at Anthropic (review, ownership, hiring) and which norms we rewrote to keep shipping.

Keynotes, demos, and conversations with the teams behind Claude. Recorded at Code w/ Claude 2026 San Francisco and ready to replay.