Routines turn Claude Code into a proactive teammate that reads your repo and opens a PR before you've opened your laptop. You'll see a routine built end to end; learn the trigger, context, and steering decisions behind any routine; and leave one /schedule command away from your first.

Keynotes, demos, and conversations with the teams behind Claude. Recorded at Code w/ Claude 2026 San Francisco and ready to replay.

Stop babysitting your agents | Session | Code w/ Claude 2026