Frontier models are getting more capable, fast. This session looks at where the capability curve is heading and what it means for developers building on Claude.

Keynotes, demos, and conversations with the teams behind Claude. Recorded at Code w/ Claude 2026 San Francisco and ready to replay.