How to apply core prompting principles to agentic systems that plan, act, and adapt.

Keynotes, demos, and conversations with the teams behind Claude. Recorded at Code w/ Claude 2026 San Francisco and ready to replay.