Adaptive thinking and effort controls give developers a new decision: how much should Claude reason for a given task? This session covers thinking budgets, effort levels, and the cost, latency, and quality tradeoffs involved.
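
One way to frame that decision is to pick the cheapest effort level that still clears a quality floor and a latency ceiling. Here is a minimal sketch of that idea, not the session's method or any Claude API. `EffortProfile`, `choose_effort`, and every number (token counts, pass rates, price, throughput) are hypothetical placeholders for values you would measure on your own tasks. It assumes thinking tokens and answer tokens share one price and one generation speed, and it ignores input cost and time to first token.

```python
from dataclasses import dataclass
from typing import Optional, Sequence

# Hypothetical placeholders, not real pricing or throughput.
USD_PER_MILLION_TOKENS = 10.0
TOKENS_PER_SECOND = 50.0


@dataclass(frozen=True)
class EffortProfile:
    """Hypothetical per-level averages from your own evaluation runs."""

    name: str
    thinking_tokens: int
    answer_tokens: int
    pass_rate: float  # fraction of eval tasks solved, from 0.0 to 1.0

    @property
    def generated_tokens(self) -> int:
        return self.thinking_tokens + self.answer_tokens

    @property
    def cost_usd(self) -> float:
        # Assumption: thinking and answer tokens share one price.
        return self.generated_tokens * USD_PER_MILLION_TOKENS / 1_000_000

    @property
    def latency_s(self) -> float:
        # Assumption: latency is generation time at a constant rate.
        return self.generated_tokens / TOKENS_PER_SECOND


def choose_effort(
    profiles: Sequence[EffortProfile],
    min_pass_rate: float,
    max_latency_s: float,
) -> Optional[EffortProfile]:
    """Return the cheapest profile meeting both limits, or None if none does."""
    viable = [
        p
        for p in profiles
        if p.pass_rate >= min_pass_rate and p.latency_s <= max_latency_s
    ]
    return min(viable, key=lambda p: p.cost_usd, default=None)


# Made-up illustrative values, not measurements.
PROFILES = [
    EffortProfile("low", thinking_tokens=500, answer_tokens=400, pass_rate=0.70),
    EffortProfile("medium", thinking_tokens=2000, answer_tokens=400, pass_rate=0.85),
    EffortProfile("high", thinking_tokens=8000, answer_tokens=400, pass_rate=0.92),
]

choice = choose_effort(PROFILES, min_pass_rate=0.80, max_latency_s=60.0)
print(choice.name if choice else "no level fits")  # prints "medium"
```

A `None` result means no level satisfies both limits, so either the quality floor or the latency ceiling has to move.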

Keynotes, demos, and conversations with the teams behind Claude. Recorded at Code w/ Claude 2026 San Francisco and ready to replay.

The thinking lever | Session | Code w/ Claude 2026