Three patterns shaped Legora's legal-AI agent: what the team could reuse from coding agents, what it had to translate, and what it had to invent. Hear Staff Software Engineer Jakob Emmerling share how Legora rebuilt document editing, linting, and bulk review around coding-agent principles, and see the agent live.

Keynotes, demos, and conversations with the teams behind Claude. Recorded at Code w/ Claude 2026 San Francisco and ready to replay.