A twenty-minute summary of what's new in Claude Code: what shipped, why we built it, and how to get started.

Keynotes, demos, and conversations with the teams behind Claude. Recorded at Code w/ Claude 2026 San Francisco and ready to replay.

What's new in Claude Code | Session | Code w/ Claude 2026