When Opus 4.5 landed, Vercel's v0 was ready on day one, not by luck but by design. Guillermo Rauch sits down with Anthropic's Angela Jiang to unpack how Vercel architects for step changes in model capability: the bets that paid off, the ones that didn't, and what becoming an "agent-pilled company" actually looks like inside a frontier platform team.

Keynotes, demos, and conversations with the teams behind Claude. Recorded at Code w/ Claude 2026 San Francisco and ready to replay.