Routines turn Claude Code into a proactive teammate that reads your repo and opens a PR before you've opened your laptop. You'll see a routine built end to end, learn the trigger, context, and steering decisions behind any routine, and leave just one /schedule command away from creating your first.

Keynotes, demos, and conversations with the teams behind Claude. Recorded at Code w/ Claude 2026 San Francisco and ready to replay.