A hands-on build session for Claude Managed Agents. You'll build a production-ready agent from scratch and deploy it, then debug and monitor it live in the developer console.

Keynotes, demos, and conversations with the teams behind Claude. Recorded at Code w/ Claude 2026 San Francisco and ready to replay.