In this hands-on workshop, you'll provision Claude in Microsoft Foundry, use Claude Code to connect it to a real Model Context Protocol (MCP) server, and build a working agent. You'll leave with running code and a cupcake to prove it.

Keynotes, demos, and conversations with the teams behind Claude. Recorded at Code w/ Claude 2026 San Francisco and ready to replay.