Three teams building AI-native products (Cognition, Gamma, and Harvey) discuss the architectural decisions behind their stacks. The conversation covers multi-agent orchestration, the Model Context Protocol (MCP) in production, autonomous agent design, and the tradeoffs each team has worked through.

Keynotes, demos, and conversations with the teams behind Claude. Recorded at Code w/ Claude 2026 San Francisco and ready to replay.