Most of the AI value in your organization is locked in isolated experiments. That is not the Agentic Enterprise we’ve been promised. AI can help us ideate, orchestrate, and complete the work, not just support it.

Keynotes, demos, and conversations with the teams behind Claude. Recorded at Code w/ Claude 2026 San Francisco and ready to replay.