Building with Claude on Google Cloud
A live build, from zero to deployed in thirty minutes. We'll create a feedback app spanning five roles and the full software lifecycle, using Claude and Google Cloud together with subagents, MCP servers, and custom skills. You can test the finished app at the end of the session.
Details
City
San Francisco, USA
Date
May 6, 2026
Time
04:05PM – 04:35PM
Speaker(s)
Ivan Nardini
Google Cloud

Anthropic's developer conference, recorded
Keynotes, demos, and conversations with the teams behind Claude. Recorded at Code w/ Claude 2026 San Francisco and ready to replay.