GitHub’s Copilot team ships Claude to millions of developers across chat, the CLI, the coding agent, and code review, making it one of the most demanding users of the Claude Platform. GitHub CPO Mario Rodriguez and Anthropic’s Brad Abrams break down how the team pushes quality up and costs down at scale, from caching and evaluation to the new Advisor strategy. Walk away with patterns you can apply to your own Claude-powered product.

Keynotes, demos, and conversations with the teams behind Claude. Recorded at Code w/ Claude 2026 San Francisco and ready to replay.