Most teams shipping AI products can't build evals that predict how a model will actually perform in production. Michele Catasta, President & Head of AI at Replit, shares how his team closed that gap with two things: ViBench, a public vibe-coding benchmark that scores whether the generated app works, and the offline/online evaluation loop behind Replit Agent, which turns weeks of engineering into compounding overnight gains. Anthropic's Hannah Moran joins to explain what separates evals that merely look rigorous from those that help teams adopt new models with confidence.

Keynotes, demos, and conversations with the teams behind Claude. Recorded at Code w/ Claude 2026 San Francisco and ready to replay.