How a marketing hire at a wholesale cigar company used Claude Code to out-ship his dev agency and become the most effective engineer his company never hired, plus the four-part framework anyone can borrow.

Keynotes, demos, and conversations with the teams behind Claude. Recorded at Code w/ Claude 2026 San Francisco and ready to replay.