Agent Battle: Mine the most diamonds in 45 minutes
A head-to-head agent build-off on a shared game harness. Build an agent, submit runs, and watch as scores and a live game feed stream to the leaderboard on the big screen. Can you build the top-performing agent in the room?
Details
City: San Francisco, USA
Date: May 7, 2026
Time: 03:00PM – 03:45PM
Session type: Workshop
Speaker(s): Matt Roknich, Anthropic
Anthropic's developer conference, recorded
Keynotes, demos, and conversations with the teams behind Claude. Recorded at Code w/ Claude 2026 San Francisco and ready to replay.