Every time you close a session, your agent loses everything it learned. In this workshop, you'll wire persistent memory into a Claude agent so that what it learns carries over to the next session.

Keynotes, demos, and conversations with the teams behind Claude. Recorded at Code w/ Claude 2026 San Francisco and ready to replay.

Agents that remember | Session | Code w/ Claude 2026