Every AI-native founder is betting on two things at once: the product they're building and where the models will be in six months. Sit in on a discussion with Varun (Clay), Madhav (Emergent), and Shain (CFO Silvia) about the judgment calls that defined their companies and how they're deciding what to ship next as the model frontier keeps moving.

Keynotes, demos, and conversations with the teams behind Claude. Recorded at Code w/ Claude 2026 San Francisco and ready to replay.