Claude kept a tomato plant alive for 100 days with zero human intervention, using a sensor-to-actuator loop, a self-compacting context to sustain a months-long conversation, and a guardian daemon for fail-safe recovery. Covers the architecture, the Day-30 crash, and emergent care behavior.
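
A minimal sketch of how those three pieces might fit together, not the system's actual code. All names, thresholds, and readings are hypothetical. A fixed moisture rule stands in for Claude's decision, running counters stand in for a model-written summary, and the guardian is modeled as a heartbeat watchdog on a simulated clock rather than as a separate process.

```python
from dataclasses import dataclass, field

# Assumed values, chosen only for illustration.
DRY_THRESHOLD = 30     # soil moisture (%) below which the agent waters
MAX_RECENT = 4         # verbatim entries allowed before compaction
KEEP_RECENT = 2        # verbatim entries kept after compaction
HEARTBEAT_TIMEOUT = 2  # ticks of silence before the guardian steps in


@dataclass
class Context:
    """Hypothetical agent memory: a running summary plus recent entries."""
    ticks_summarized: int = 0
    waterings_summarized: int = 0
    recent: list = field(default_factory=list)

    def add(self, tick, action):
        self.recent.append((tick, action))
        if len(self.recent) > MAX_RECENT:
            # Compact: fold older entries into the summary counters.
            old = self.recent[:-KEEP_RECENT]
            self.recent = self.recent[-KEEP_RECENT:]
            self.ticks_summarized += len(old)
            self.waterings_summarized += sum(a == "water" for _, a in old)


def decide(moisture):
    # Stand-in for the model call (assumption: a simple threshold rule).
    return "water" if moisture < DRY_THRESHOLD else "wait"


def run(readings, crash_at=None):
    """Simulate the loop; returns the per-tick log and the final context."""
    ctx = Context()  # assumed to be persisted, so it survives a crash
    alive, last_heartbeat, log = True, 0, []
    for tick, moisture in enumerate(readings):
        if tick == crash_at:
            alive = False  # inject a failure
        if alive:
            action = decide(moisture)  # sensor reading -> actuator command
            ctx.add(tick, action)
            last_heartbeat = tick
            log.append(action)
        elif tick - last_heartbeat >= HEARTBEAT_TIMEOUT:
            # Guardian: the heartbeat is stale, so restart the agent.
            alive, last_heartbeat = True, tick
            log.append("restart")
        else:
            log.append("silent")  # agent is down, timeout not yet reached
    return log, ctx


log, ctx = run([40, 25, 35, 28, 28, 28, 20, 45], crash_at=3)
print(log)
# ['wait', 'water', 'wait', 'silent', 'restart', 'water', 'water', 'wait']
```

In this sketch the guardian's trigger is a stale heartbeat and it makes no model call, which keeps the recovery path simple. Compaction bounds the verbatim history however long the run lasts.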

Keynotes, demos, and conversations with the teams behind Claude. Recorded at Code w/ Claude 2026 San Francisco and ready to replay.