A scientist-founder built BioKEA's full biodiversity discovery stack with Claude as the primary coding partner: a sample-to-publication pipeline, analysis dashboards, citizen science games, and internal tools. This session covers the patterns that worked, and why taste and domain judgment become the real leverage when generating code is cheap.

Keynotes, demos, and conversations with the teams behind Claude. Recorded at Code w/ Claude 2026 San Francisco and ready to replay.