Making company operations fully legible to Claude. A single append-only log captures all unstructured activity (coding sessions, Slack, calls), and Claude guides product roadmaps, project planning, and coordination with real authority.
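
To make the single append-only log concrete, here is a minimal sketch of one way such a log could work, assuming a single writer and a local JSON Lines file. The names `Event` and `ActivityLog`, the fields, the storage format, and the sample entries are all hypothetical and are not taken from the session.

```python
import json
import os
import tempfile
from dataclasses import asdict, dataclass
from typing import Iterator, Optional


@dataclass(frozen=True)
class Event:
    # Hypothetical schema, assumed for illustration only.
    seq: int     # position in the log, assigned at append time
    source: str  # e.g. "coding_session", "slack", "call"
    actor: str   # who produced the activity
    text: str    # the unstructured content, stored as-is


class ActivityLog:
    """Hypothetical append-only log; assumes a single writer."""

    def __init__(self, path: str) -> None:
        self.path = path
        # Resume numbering after any events already on disk.
        self._next_seq = sum(1 for _ in self.read())

    def append(self, source: str, actor: str, text: str) -> Event:
        event = Event(self._next_seq, source, actor, text)
        # Mode "a" only adds to the end; there is no update or delete method.
        with open(self.path, "a", encoding="utf-8") as f:
            # json.dumps escapes newlines, so each event occupies one line.
            f.write(json.dumps(asdict(event)) + "\n")
        self._next_seq += 1
        return event

    def read(self, since: int = 0, source: Optional[str] = None) -> Iterator[Event]:
        # Replay events in order, optionally from an offset or for one source.
        if not os.path.exists(self.path):
            return
        with open(self.path, encoding="utf-8") as f:
            for line in f:
                event = Event(**json.loads(line))
                if event.seq >= since and source in (None, event.source):
                    yield event


# Usage with made-up sample entries.
with tempfile.TemporaryDirectory() as tmp:
    log = ActivityLog(os.path.join(tmp, "activity.jsonl"))
    log.append("slack", "alice", "Should search ship before billing?")
    log.append("call", "bob", "Customer asked for search.")
    log.append("coding_session", "alice", "Prototyped the search index.")
    history = list(log.read())
    recent = [e.source for e in log.read(since=1)]
    print(recent)  # ['call', 'coding_session']
```

Because entries are never rewritten, a reader can remember the last `seq` it processed and fetch only newer activity, with every source appearing in one shared order.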

Keynotes, demos, and conversations with the teams behind Claude. Recorded at Code w/ Claude 2026 San Francisco and ready to replay.

Claude & the self-driving company | Session | Code w/ Claude 2026