The founder behind the Claude Code hackathon-winning Elisa project on keeping Claude Code's output architecturally coherent at ~10k lines/day: CLAUDE.md at every directory level as a system prompt for the codebase, a staleness table so docs never rot, and a full backend rewrite finished in one evening because the architectural boundaries were right.

Keynotes, demos, and conversations with the teams behind Claude. Recorded at Code w/ Claude 2026 San Francisco and ready to replay.