Community general session
Details
City: San Francisco, USA
Date: May 7, 2026
Time: 09:30 AM – 09:45 AM
Speaker(s): Boris Cherny, Anthropic
Anthropic's developer conference, recorded
Keynotes, demos, and conversations with the teams behind Claude. Recorded at Code w/ Claude 2026 San Francisco and ready to replay.