When does logic belong in a tool, a skill, or a subagent? You'll learn the decision framework by doing: inherit a 402-line inventory agent, decompose it live on Claude Managed Agents, and run evals after every change to see which results flip.

Keynotes, demos, and conversations with the teams behind Claude. Recorded at Code w/ Claude 2026 San Francisco and ready to replay.