Connect a GitHub repo or paste a URL and get a fully branded documentation site generated by Claude. It runs on a multi-agent architecture: clean context windows, sandboxed agents with Unix tools, and understanding agents kept separate from writing agents. Signups have doubled since it shipped.
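
A minimal sketch of how that split might look, assuming one understanding pass and one writing pass per file. Every name here (`run_tool`, `call_model`, `understand`, `write_page`, `Note`), the prompts, and the tool allow-list are hypothetical, not the product's code. `call_model` is a stub standing in for a real Claude call, and an allow-list plus a working directory only stands in for a real sandbox.

```python
import subprocess
import tempfile
from dataclasses import dataclass
from pathlib import Path

# Assumption: a small set of read-only Unix tools. This is not real isolation;
# a production sandbox would use a container or VM.
ALLOWED_TOOLS = {"ls", "cat", "grep"}


@dataclass(frozen=True)
class Note:
    """Hypothetical hand-off format between the two kinds of agent."""
    path: str
    summary: str


def run_tool(repo: Path, argv: list) -> str:
    """Run an allow-listed Unix tool with the repo as working directory."""
    if argv[0] not in ALLOWED_TOOLS:
        raise PermissionError(f"tool not allowed: {argv[0]}")
    result = subprocess.run(
        argv, cwd=repo, capture_output=True, text=True, timeout=10, check=True
    )
    return result.stdout


def call_model(messages: list) -> str:
    """Hypothetical stub for a model call: returns the last message's first line."""
    lines = messages[-1]["content"].splitlines()
    return lines[0] if lines else ""


def understand(repo: Path) -> list:
    """Understanding agent: reads top-level files and produces notes."""
    notes = []
    for name in sorted(run_tool(repo, ["ls"]).splitlines()):
        if not (repo / name).is_file():
            continue  # skip directories to keep the sketch short
        source = run_tool(repo, ["cat", "--", name])
        # A new message list per file keeps each context window clean.
        messages = [
            {"role": "user", "content": "Summarize the next file."},
            {"role": "user", "content": source},
        ]
        notes.append(Note(name, call_model(messages)))
    return notes


def write_page(note: Note) -> str:
    """Writing agent: sees only the note, with no repo path and no tools."""
    messages = [
        {"role": "user", "content": "Write a docs page from the next note."},
        {"role": "user", "content": note.summary},
    ]
    return f"# {note.path}\n\n{call_model(messages)}\n"


if __name__ == "__main__":
    with tempfile.TemporaryDirectory() as tmp:
        repo = Path(tmp)
        (repo / "calc.py").write_text("def add(a, b):\n    return a + b\n")
        for note in understand(repo):
            print(write_page(note))
```

In this sketch the writer never sees raw source or tool output, so its context holds only the distilled notes.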

Keynotes, demos, and conversations with the teams behind Claude. Recorded at Code w/ Claude 2026 San Francisco and ready to replay.