Hex's dreaming infrastructure transforms end-user agent interactions into trusted, governed data context validated by the data team. A highly practical session for anyone building dreaming systems, including the missteps made along the way.

Keynotes, demos, and conversations with the teams behind Claude. Recorded at Code w/ Claude 2026 San Francisco and ready to replay.