One person (plus Claude) resurrected a 1999 Visual Basic 6 MMORPG by letting Claude first explore the original game, then build its own tools, and finally port the game to a modern stack with remarkably little friction. This session shows how building context up front makes Claude dramatically more effective downstream.

Keynotes, demos, and conversations with the teams behind Claude. Recorded at Code w/ Claude 2026 San Francisco and ready to replay.

Era Online: Resurrecting a 1999 MMORPG with Claude Code | Session | Code w/ Claude 2026