"Build better evals" is the most repeated advice in AI engineering. The hard part is following it when the output is a slide deck. In 45 minutes you'll wire up a Managed Agent that generates decks, score its output against SlidesBench, and iterate on the prompt based on what fails. You'll leave knowing how to turn "this looks bad" into a number you can move, with a working eval loop to prove it.
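
For a feel of that generate, score, iterate loop, here is a minimal sketch under stated assumptions. It does not use the Managed Agent API or SlidesBench's actual metrics. The `Slide` type, the three checks and their thresholds, the `FIXES` prompt patches, and `fake_agent` are all hypothetical stand-ins, with simple rule-based checks swapped in for real scoring.

```python
from dataclasses import dataclass
from typing import Callable


@dataclass
class Slide:  # Hypothetical, simplified slide representation.
    title: str
    bullets: list[str]


# Assumed checks and thresholds (not SlidesBench metrics).
CHECKS: dict[str, Callable[[Slide], bool]] = {
    "has_title": lambda s: bool(s.title.strip()),
    "few_bullets": lambda s: len(s.bullets) <= 5,
    "short_bullets": lambda s: all(len(b.split()) <= 12 for b in s.bullets),
}

# Hypothetical prompt patch for each check.
FIXES = {
    "has_title": "Give every slide a title.",
    "few_bullets": "Use at most 5 bullets per slide.",
    "short_bullets": "Keep each bullet to 12 words or fewer.",
}


def score(deck: list[Slide]) -> dict[str, float]:
    """Return the fraction of slides passing each check (0.0 for an empty deck)."""
    if not deck:
        return {name: 0.0 for name in CHECKS}
    return {name: sum(check(s) for s in deck) / len(deck)
            for name, check in CHECKS.items()}


def eval_loop(generate: Callable[[str], list[Slide]], prompt: str,
              rounds: int = 3) -> list[tuple[str, float]]:
    """Generate, score, patch the prompt for the worst check, and repeat."""
    history = []
    for _ in range(rounds):
        scores = score(generate(prompt))
        history.append((prompt, sum(scores.values()) / len(scores)))
        worst = min(scores, key=scores.get)
        # Stop when everything passes or this patch was already tried.
        if scores[worst] == 1.0 or FIXES[worst] in prompt:
            break
        prompt += "\n" + FIXES[worst]
    return history


def fake_agent(prompt: str) -> list[Slide]:
    """Hypothetical stand-in for the agent: overfills a slide unless told not to."""
    n = 4 if FIXES["few_bullets"] in prompt else 8
    return [Slide("Intro", ["Why evals matter"]),
            Slide("Results", ["One point"] * n)]


history = eval_loop(fake_agent, "Make a deck about evals.")
print([round(mean, 2) for _, mean in history])  # prints [0.83, 1.0]
```

Keeping a score per check, rather than only the average, tells you which failure to address in the next prompt revision.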

Keynotes, demos, and conversations with the teams behind Claude. Recorded at Code w/ Claude 2026 San Francisco and ready to replay.