Evals for subjective, stateful agents
A rubric-driven, replayable eval system, built from real user projects, delivers quality, cost, latency, error, and token signals in under 6 hours per model change. It has since evolved into a development flywheel powered by signals of real user dissatisfaction.
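
The abstract does not spell out how the system works, so the following is only a minimal sketch of one way to replay recorded projects and score them against a rubric. The names (Case, RunResult, evaluate), the boolean rubric checks, the equal weighting of criteria, and scoring a crashed run as zero are all assumptions for illustration, not the speakers' implementation.

```python
import copy
from dataclasses import dataclass
from statistics import fmean
from typing import Callable


# All names and fields below are hypothetical.
@dataclass
class Case:
    initial_state: dict      # snapshot of a user project before the session
    user_turns: list[str]    # recorded user requests to replay
    rubric: dict[str, Callable[[dict], bool]]  # assumed non-empty


@dataclass
class RunResult:
    final_state: dict
    tokens: int
    cost_usd: float
    latency_s: float


Agent = Callable[[dict, list[str]], RunResult]


def evaluate(agent: Agent, cases: list[Case]) -> dict[str, float]:
    """Replay every case against an agent and aggregate five signals."""
    if not cases:
        raise ValueError("at least one case is required")

    scores: list[float] = []
    runs: list[RunResult] = []
    errors = 0
    for case in cases:
        # Copy the snapshot so a stateful agent cannot alter the stored case.
        state = copy.deepcopy(case.initial_state)
        try:
            run = agent(state, list(case.user_turns))
        except Exception:
            # Assumption: a crashed run is an error and scores zero quality.
            errors += 1
            scores.append(0.0)
            continue
        runs.append(run)
        # Assumption: criteria are pass/fail and equally weighted.
        passed = [check(run.final_state) for check in case.rubric.values()]
        scores.append(sum(passed) / len(passed))

    def avg(values: list[float]) -> float:
        return fmean(values) if values else 0.0

    # Cost, latency, and tokens are averaged over completed runs only.
    return {
        "quality": avg(scores),
        "error_rate": errors / len(cases),
        "cost_usd": avg([r.cost_usd for r in runs]),
        "latency_s": avg([r.latency_s for r in runs]),
        "tokens": avg([r.tokens for r in runs]),
    }
```

Because each replay starts from a fresh copy of the same snapshot, two model versions can be compared on identical inputs. For subjective criteria, a rubric check could wrap a human label or a model-based grader instead of a simple predicate.
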
Details
City: San Francisco, USA
Date: May 7, 2026
Time: 11:30AM – 12:00PM
Speakers: Yikai Zhu (Descript), Ajay Arasanipalai (Descript)
Anthropic's developer conference, recorded
Keynotes, demos, and conversations with the teams behind Claude. Recorded at Code w/ Claude 2026 San Francisco and ready to replay.