How we Claude Code
See how Anthropic engineers actually use Claude Code day to day. You'll configure a real repo the way we do internally, with project context files, custom commands, hooks, and subagents. Then you'll run the same task on both the stock setup and the tuned one and see the difference for yourself.
Details
City: San Francisco, USA
Date: May 7, 2026
Time: 10:00AM – 10:45AM
Session type: Workshop
Speaker(s): Thariq Shihipar, Anthropic
Anthropic's developer conference, recorded
Keynotes, demos, and conversations with the teams behind Claude. Recorded at Code w/ Claude 2026 San Francisco and ready to replay.