A personal injury lawyer with zero coding background won the Claude Code Global hackathon, then took CrossBeam, an AI permit review system, into production pilots with cities. Every feature traces back to a recorded conversation with a domain expert: the "listen first" method for knowing what to build.

Keynotes, demos, and conversations with the teams behind Claude. Recorded at Code w/ Claude 2026 San Francisco and ready to replay.