Agent orchestration and team-wide collaborative planning that feed into Claude Code. Improving the input given to Claude Code serves as the upfront guardrail for code quality; core code reviews serve as the downstream guardrail.

Keynotes, demos, and conversations with the teams behind Claude. Recorded at Code w/ Claude 2026 San Francisco and ready to replay.

Measure twice, cut once: Closing the gap between AI intent and execution | Session | Code w/ Claude 2026