A cardiologist built pre-visit and post-visit clinical workflow tools, using Claude both as a coding partner and as the AI embedded in the tools themselves. This session covers the full loop from clinical frustration to shipped software, plus EHR integration, HIPAA, and why engineers matter more, not less.

Keynotes, demos, and conversations with the teams behind Claude. Recorded at Code w/ Claude 2026 San Francisco and ready to replay.