Ship your first Managed Agent
Build and ship a working incident-investigator agent on Anthropic's Managed Agents platform: define an Agent, Environment, and Session, stream events, and wire up custom tools, all in six functions. You'll leave with a running agent, the mental model for the server-side loop, and a roadmap to production features like subagents, vaults, and memory.
Details
City: San Francisco, USA
Date: May 7, 2026
Time: 11:00AM – 11:45AM
Session type: Workshop
Speaker(s): Gagan Bhat, Anthropic
Anthropic's developer conference, recorded
Keynotes, demos, and conversations with the teams behind Claude. Recorded at Code w/ Claude 2026 San Francisco and ready to replay.