In 45 minutes, you'll set up Claude Code on Amazon Bedrock, teach it your team's conventions with a CLAUDE.md file, and turn your everyday workflows into reusable agent skills. You'll leave with a working agentic development environment on Bedrock, tuned to your team.

Keynotes, demos, and conversations with the teams behind Claude. Recorded at Code w/ Claude 2026 San Francisco and ready to replay.