Cut cost, manage context, boost intelligence. In this session, we'll show you how to put our latest platform capabilities to work. Through live demos, you'll see what great prompt caching looks like; learn to keep context lean for long-running agents with tool search, programmatic tool calling, and compaction; and use the advisor strategy for a cost-effective intelligence boost. Together, these techniques form a set of patterns you can apply to your agents today to get more from every token.

Keynotes, demos, and conversations with the teams behind Claude. Recorded at Code w/ Claude 2026 San Francisco and ready to replay.