Local agents hit a ceiling: they compete for your machine's resources, can't verify their own work, and bottleneck at one or two tasks at a time. Alexi Robbins, Head of Engineering for Cursor's async agents, shares how the team gave each agent its own isolated VM so agents can write code, spin up browsers, test their own changes, and deliver merge-ready PRs in parallel. These agents are now behind 30%+ of Cursor's internal merged PRs.

Keynotes, demos, and conversations with the teams behind Claude. Recorded at Code w/ Claude 2026 San Francisco and ready to replay.