At Datadog, 90% of engineers adopted AI coding tools for production work in the last four months, with Claude Code driving two-thirds of that usage. As sessions grew more ambitious, the tools they produced for verification, debugging, and orchestration sprawled into unmaintainable one-offs. Sesh Nalla, VP of Engineering, shares how Datadog built Temper, a constrained framework that instead produces secure, reusable tools that compound across sessions and teams.

Keynotes, demos, and conversations with the teams behind Claude. Recorded at Code w/ Claude 2026 San Francisco and ready to replay.