Building agents used to mean spending development cycles on securing infrastructure, managing state, handling permissions, and reworking your agent loops for every model upgrade. Managed Agents, on the Claude Platform, now handles that layer for you. This session covers how to build and deploy a production-grade agent at scale.

Keynotes, demos, and conversations with the teams behind Claude. Recorded at Code w/ Claude 2026 San Francisco and ready to replay.

How to get to production faster with Claude Managed Agents | Session | Code w/ Claude 2026