Ever wonder how the people on the Claude Code team use Claude Code themselves? Watch Boris Cherny, Head of Claude Code, and Jarred Sumner, creator of Bun, livestream their everyday workflows together.

Keynotes, demos, and conversations with the teams behind Claude. Recorded at Code w/ Claude 2026 San Francisco and ready to replay.

Live coding session with Boris Cherny and Jarred Sumner | Session | Code w/ Claude 2026