This session covers how memory and dreaming turn Claude Managed Agents into self-learning systems. It walks through design considerations for memory architectures and explains how dreaming verifies and enriches memory between sessions.

Keynotes, demos, and conversations with the teams behind Claude. Recorded at Code w/ Claude 2026 San Francisco and ready to replay.

Memory and dreaming for self-learning agents | Session | Code w/ Claude 2026