Stop babysitting your AI and start orchestrating it: a walkthrough of the workflows Claude Code engineers use to get the most out of the agent.

Keynotes, demos, and conversations with the teams behind Claude, recorded at Code w/ Claude 2026 San Francisco and ready to replay.