When agentic coding goes from an individual tool to the org-wide default, the tool isn't the hard part; your processes are. Fiona Fung, Director of Engineering for Claude Code, walks through what broke at Anthropic (review, ownership, hiring) and the norms we had to rewrite to keep shipping.

Keynotes, demos, and conversations with the teams behind Claude. Recorded at Code w/ Claude 2026 San Francisco and ready to replay.