Netflix scales Claude Code across 3,000+ developers using a maturity model that separates "uses AI" from "productively changes how software gets built." Eric Wendelin walks you through the model's proficiencies and skills, the infrastructure for measuring them, and the lessons learned along the way.

Keynotes, demos, and conversations with the teams behind Claude. Recorded at Code w/ Claude 2026 San Francisco and ready to replay.