The capability curve
Frontier models are getting more capable, fast. This session covers where the capability curve is going and what it means for developers building on Claude.
Details
City: San Francisco, USA
Date: May 6, 2026
Time: 05:35PM – 06:05PM
Speaker(s): Alex Albert, Anthropic

Anthropic's developer conference, recorded
Keynotes, demos, and conversations with the teams behind Claude. Recorded at Code w/ Claude 2026 San Francisco and ready to replay.