Over the last year, capabilities that used to require heavy scaffolding have moved into the model: reliable tool use, context management, writing and running code, computer use, and more. This session walks through these capabilities, shows what changed between model generations, and demonstrates how they compose into agents that finish work instead of just starting it.

Keynotes, demos, and conversations with the teams behind Claude. Recorded at Code w/ Claude 2026 San Francisco and ready to replay.

The expanding toolkit | Session | Code w/ Claude 2026