How to build and maintain production prompts through model and architecture migration
Keynotes, demos, and conversations with the teams behind Claude. Recorded at Code w/ Claude 2026 San Francisco and ready to replay.