Adaptive thinking and effort controls give developers a new decision: how much should Claude reason for a given task? This session covers thinking budgets, effort levels, and the cost, latency, and quality tradeoffs involved.
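
One way to frame that decision is as a constrained choice: take the cheapest setting that still clears a quality floor and a latency ceiling. Here is a minimal sketch of that idea, not the session's method or Claude's API. The level names, token counts, quality scores, throughput, price, and helper names are all hypothetical placeholders, and it assumes cost and latency grow linearly with generated tokens.

```python
from dataclasses import dataclass
from typing import Optional, Sequence

# Hypothetical constants; replace them with your own measurements.
ANSWER_TOKENS = 500        # assumed length of the visible answer
TOKENS_PER_SECOND = 50.0   # assumed generation throughput
COST_PER_TOKEN = 0.00001   # assumed flat price per generated token


@dataclass(frozen=True)
class EffortProfile:
    """Hypothetical summary of one effort level on one kind of task."""
    name: str
    thinking_tokens: int  # typical tokens spent reasoning
    quality: float        # score on your own eval set, from 0 to 1

    def latency_s(self) -> float:
        # Assumption: latency is linear in total generated tokens.
        return (self.thinking_tokens + ANSWER_TOKENS) / TOKENS_PER_SECOND

    def cost(self) -> float:
        # Assumption: thinking and answer tokens share one price.
        return (self.thinking_tokens + ANSWER_TOKENS) * COST_PER_TOKEN


def pick_effort(
    profiles: Sequence[EffortProfile],
    min_quality: float,
    max_latency_s: float,
) -> Optional[EffortProfile]:
    """Return the cheapest profile meeting both limits, or None if none does."""
    feasible = [
        p for p in profiles
        if p.quality >= min_quality and p.latency_s() <= max_latency_s
    ]
    return min(feasible, key=EffortProfile.cost, default=None)


# Placeholder values for illustration only, not measured results.
PROFILES = [
    EffortProfile("low", 500, 0.70),      # 20 s under the assumptions above
    EffortProfile("medium", 2000, 0.85),  # 50 s
    EffortProfile("high", 8000, 0.92),    # 170 s
]

choice = pick_effort(PROFILES, min_quality=0.80, max_latency_s=60.0)
print(choice.name if choice else "no level fits")  # prints "medium"
```

Returning None when no level fits keeps the tradeoff visible: the caller has to relax either the quality floor or the latency ceiling rather than silently missing one of them.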

Keynotes, demos, and conversations with the teams behind Claude. Recorded at Code w/ Claude 2026 San Francisco and ready to replay.