What's new in Claude Code
A twenty-minute summary of what's new in Claude Code: what shipped, why we built it, and how to get started.
Details
City: San Francisco, USA
Date: May 6, 2026
Time: 10:30AM – 11:00AM
Speaker(s): Dickson Tsai, Anthropic

Anthropic's developer conference, recorded
Keynotes, demos, and conversations with the teams behind Claude. Recorded at Code w/ Claude 2026 San Francisco and ready to replay.