The mechanics that separate basic Claude Code use from real leverage: writing CLAUDE.md well, wiring in tools with MCP, packaging team knowledge as skills, and using auto mode safely.

Demos and office hours run all day. Drop by for a demo between sessions, and sign up in advance for office hours. All times are in Japan Standard Time (JST).

A note on language: sessions run primarily in English, with some in Japanese (marked on the agenda), and live simultaneous interpretation is available in both directions throughout the event. Office hours are held in English.

08:00 – 09:00
Check-in and breakfast

09:00 – 10:00
Opening keynote · (Main stage) · Angela Jiang (Anthropic), Cat Wu (Anthropic), Dianne Penn (Anthropic), Katelyn Lesse (Anthropic)

10:00 – 10:30
Morning break

10:30 – 11:00
What's new in Claude Code · (Main stage) · Charmaine Lee (Anthropic)
Memory and dreaming for self-learning agents · (Breakout stage) · Mahesh Murag (Anthropic)

10:30 – 11:15
Picking the right model · (Workshop) · Rodrigo Olivares (Anthropic)

11:15 – 11:45
The expanding toolkit · (Breakout stage) · Jake Dejno (Anthropic)

11:30 – 12:15
Beyond the basics with Claude Code · (Workshop) · Sosuke Suzuki (Anthropic)

12:00 – 12:30
How to get to production faster with Claude Managed Agents · (Main stage) · Jess Yan (Anthropic), Michael Cohen (Anthropic), Yusuke Kaji (Rakuten Group, Inc.)
From "AI-assisted" to "AI-delegated": Redesigning the development process to standardize AI across the org · (Breakout stage // presented in Japanese) · Kohei Noguchi (CyberAgent, Inc. / MG-DX Inc.)

12:30 – 14:00
Lunch

12:30 – 13:15
Stop babysitting your agents · (Workshop) · Sid Bidasaria (Anthropic)

13:30 – 14:15
AI with Claude on AWS: From code to orchestration · (Workshop // presented in Japanese) · Kazuya Iwami (AWS)

13:50 – 14:20
Rakuten's AI-nization: Autonomy × empowerment · (Main stage // presented in Japanese) · Yusuke Kaji (Rakuten Group, Inc.)
The thinking lever · (Breakout stage) · Donny Greenberg (Anthropic)

14:30 – 15:15

14:35 – 15:05
Building an AI-native engineering organization at Mizuho · (Main stage // presented in Japanese) · Kentaro Someya (Mizuho Financial Group, Inc.), Tatsuto Fujii (Mizuho Financial Group, Inc.)
Running an AI-native engineering org · (Breakout stage) · Fiona Fung (Anthropic)

15:20 – 15:50
The capability curve · (Main stage) · Theo Chu (Anthropic)
Rebuilding SaaS for AI: Where the done-for-you experience finally began · (Breakout stage // presented in Japanese) · Ryu Yokoji (freee K.K.)

15:30 – 16:15
Build AI agents using Claude in Microsoft Foundry · (Workshop // presented in Japanese) · Madoka Chiyoda (Microsoft), Nobu Tanahashi (Microsoft)

16:05 – 16:35
How NRI picks models with business-task benchmarks: A continuous eval loop for enterprise adoption · (Main stage // presented in Japanese) · Yuki Kitamura (Nomura Research Institute, Ltd.)
Building with Claude on Google Cloud · (Breakout stage // presented in Japanese) · Ivan Nardini (Google Cloud), Kaz Sato (Google Cloud)

16:30 – 17:15
Build a proactive agent workflow with Claude Code · (Workshop) · Ash Prabaker (Anthropic), Christian Ryan (Anthropic)

16:50 – 17:20
Getting more out of the Claude Platform · (Main stage) · Brad Abrams (Anthropic), Rod Howarth (Anthropic)
Toward human-on-the-loop: How Mercari is transforming our software development into AI-native · (Breakout stage // presented in Japanese) · Yu Nakai (Mercari, Inc.)

17:30 – 18:15
The prompting playbook · (Workshop) · Hannah Moran (Anthropic)

17:35 – 18:05
The democratization of software development, and the future of the Japanese community · (Main stage // presented in Japanese) · Junichiro Tsuji (Anthropic)

18:00 – 20:00
Evening reception

Keynotes, demos, and conversations with the teams behind Claude. Recorded at Code w/ Claude 2026 Tokyo and ready to replay.