In this hands-on workshop, you'll provision Claude in Microsoft Foundry, connect it to a real Model Context Protocol (MCP) server with Claude Code, and build a working agent. You'll leave with running code and a cupcake to prove it.

Demos and office hours run all day. Drop by for a demo between sessions, and sign up in advance for office hours. All times are in Japan Standard Time (JST).

A note on language: sessions run primarily in English, with some in Japanese (marked on the agenda). Live simultaneous interpretation is available in both directions throughout the event. Office hours are held in English.

08:00 – 09:00
Check-in and breakfast
09:00 – 10:00
Opening keynote · (Main stage) · Angela Jiang, Anthropic; Cat Wu, Anthropic; Dianne Penn, Anthropic; Katelyn Lesse, Anthropic
10:00 – 10:30
Morning break
10:30 – 11:00
What's new in Claude Code · (Main stage) · Charmaine Lee, Anthropic
Memory and dreaming for self-learning agents · (Breakout stage) · Mahesh Murag, Anthropic
10:30 – 11:15
Picking the right model · (Workshop) · Rodrigo Olivares, Anthropic
11:15 – 11:45
The expanding toolkit · (Breakout stage) · Jake Dejno, Anthropic
11:30 – 12:15
Beyond the basics with Claude Code · (Workshop) · Sosuke Suzuki, Anthropic
12:00 – 12:30
How to get to production faster with Claude Managed Agents · (Main stage) · Jess Yan, Anthropic; Michael Cohen, Anthropic; Yusuke Kaji, Rakuten Group, Inc.
From "AI-assisted" to "AI-delegated": Redesigning the development process to standardize AI across the org · (Breakout stage // presented in Japanese) · Kohei Noguchi, CyberAgent, Inc. / MG-DX Inc.
12:30 – 14:00
Lunch
12:30 – 13:15
Stop babysitting your agents · (Workshop) · Sid Bidasaria, Anthropic
13:30 – 14:15
AI with Claude on AWS: From code to orchestration · (Workshop // presented in Japanese) · Kazuya Iwami, AWS
13:50 – 14:20
Rakuten's AI-nization: Autonomy × empowerment · (Main stage // presented in Japanese) · Yusuke Kaji, Rakuten Group, Inc.
The thinking lever · (Breakout stage) · Donny Greenberg, Anthropic
14:30 – 15:15
14:35 – 15:05
Building an AI-native engineering organization at Mizuho · (Main stage // presented in Japanese) · Kentaro Someya, Mizuho Financial Group, Inc.; Tatsuto Fujii, Mizuho Financial Group, Inc.
Running an AI-native engineering org · (Breakout stage) · Fiona Fung, Anthropic
15:20 – 15:50
The capability curve · (Main stage) · Theo Chu, Anthropic
Rebuilding SaaS for AI: Where the done-for-you experience finally began · (Breakout stage // presented in Japanese) · Ryu Yokoji, freee K.K.
15:30 – 16:15
Build AI agents using Claude in Microsoft Foundry · (Workshop // presented in Japanese) · Madoka Chiyoda, Microsoft; Nobu Tanahashi, Microsoft
16:05 – 16:35
How NRI picks models with business-task benchmarks: A continuous eval loop for enterprise adoption · (Main stage // presented in Japanese) · Yuki Kitamura, Nomura Research Institute, Ltd.
Building with Claude on Google Cloud · (Breakout stage // presented in Japanese) · Ivan Nardini, Google Cloud; Kaz Sato, Google Cloud
16:30 – 17:15
Build a proactive agent workflow with Claude Code · (Workshop) · Ash Prabaker, Anthropic; Christian Ryan, Anthropic
16:50 – 17:20
Getting more out of the Claude Platform · (Main stage) · Brad Abrams, Anthropic; Rod Howarth, Anthropic
Toward human-on-the-loop: How Mercari is transforming our software development into AI-native · (Breakout stage // presented in Japanese) · Yu Nakai, Mercari, Inc.
17:30 – 18:15
The prompting playbook · (Workshop) · Hannah Moran, Anthropic
17:35 – 18:05
The democratization of software development, and the future of the Japanese community · (Main stage // presented in Japanese) · Junichiro Tsuji, Anthropic
18:00 – 20:00
Evening reception

Keynotes, demos, and conversations with the teams behind Claude. Recorded at Code w/ Claude 2026 Tokyo and ready to replay.