A hands-on build session for Claude Managed Agents. You'll deploy a production-ready agent from scratch, then debug and monitor it live in the developer console.

Demos and office hours run all day. Drop by for a demo between sessions, and sign up in advance for office hours. All times are in Japan Standard Time (JST).

A note on language: sessions run primarily in English, with some in Japanese (marked on the agenda). Live simultaneous interpretation is available in both directions throughout the event. Office hours are held in English.

08:00 – 09:00
Check-in and breakfast

09:00 – 10:00
Opening keynote · (Main stage) · Angela Jiang (Anthropic), Cat Wu (Anthropic), Dianne Penn (Anthropic), Katelyn Lesse (Anthropic)

10:00 – 10:30
Morning break

10:30 – 11:00
What's new in Claude Code · (Main stage) · Charmaine Lee (Anthropic)
Memory and dreaming for self-learning agents · (Breakout stage) · Mahesh Murag (Anthropic)

10:30 – 11:15
Picking the right model · (Workshop) · Rodrigo Olivares (Anthropic)

11:15 – 11:45
The expanding toolkit · (Breakout stage) · Jake Dejno (Anthropic)

11:30 – 12:15
Beyond the basics with Claude Code · (Workshop) · Sosuke Suzuki (Anthropic)

12:00 – 12:30
How to get to production faster with Claude Managed Agents · (Main stage) · Jess Yan (Anthropic), Michael Cohen (Anthropic), Yusuke Kaji (Rakuten Group, Inc.)
From "AI-assisted" to "AI-delegated": Redesigning the development process to standardize AI across the org · (Breakout stage // presented in Japanese) · Kohei Noguchi (CyberAgent, Inc. / MG-DX Inc.)

12:30 – 14:00
Lunch

12:30 – 13:15
Stop babysitting your agents · (Workshop) · Sid Bidasaria (Anthropic)

13:30 – 14:15
AI with Claude on AWS: From code to orchestration · (Workshop // presented in Japanese) · Kazuya Iwami (AWS)

13:50 – 14:20
Rakuten's AI-nization: Autonomy × empowerment · (Main stage // presented in Japanese) · Yusuke Kaji (Rakuten Group, Inc.)
The thinking lever · (Breakout stage) · Donny Greenberg (Anthropic)

14:30 – 15:15

14:35 – 15:05
Building an AI-native engineering organization at Mizuho · (Main stage // presented in Japanese) · Kentaro Someya (Mizuho Financial Group, Inc.), Tatsuto Fujii (Mizuho Financial Group, Inc.)
Running an AI-native engineering org · (Breakout stage) · Fiona Fung (Anthropic)

15:20 – 15:50
The capability curve · (Main stage) · Theo Chu (Anthropic)
Rebuilding SaaS for AI: Where the done-for-you experience finally began · (Breakout stage // presented in Japanese) · Ryu Yokoji (freee K.K.)

15:30 – 16:15
Build AI agents using Claude in Microsoft Foundry · (Workshop // presented in Japanese) · Madoka Chiyoda (Microsoft), Nobu Tanahashi (Microsoft)

16:05 – 16:35
How NRI picks models with business-task benchmarks: A continuous eval loop for enterprise adoption · (Main stage // presented in Japanese) · Yuki Kitamura (Nomura Research Institute, Ltd.)
Building with Claude on Google Cloud · (Breakout stage // presented in Japanese) · Ivan Nardini (Google Cloud), Kaz Sato (Google Cloud)

16:30 – 17:15
Build a proactive agent workflow with Claude Code · (Workshop) · Ash Prabaker (Anthropic), Christian Ryan (Anthropic)

16:50 – 17:20
Getting more out of the Claude Platform · (Main stage) · Brad Abrams (Anthropic), Rod Howarth (Anthropic)
Toward human-on-the-loop: How Mercari is transforming our software development into AI-native · (Breakout stage // presented in Japanese) · Yu Nakai (Mercari, Inc.)

17:30 – 18:15
The prompting playbook · (Workshop) · Hannah Moran (Anthropic)

17:35 – 18:05
The democratization of software development, and the future of the Japanese community · (Main stage // presented in Japanese) · Junichiro Tsuji (Anthropic)

18:00 – 20:00
Evening reception

Keynotes, demos, and conversations with the teams behind Claude. Recorded at Code w/ Claude 2026 Tokyo and ready to replay.