A live build from zero to deployed in thirty minutes. We'll build a feedback app spanning five roles and the full software lifecycle, using Claude and Google Cloud alongside subagents, MCP servers, and custom skills. You can test the finished app at the end of the session.

Demos and office hours run all day. Drop by for a demo between sessions, and sign up in advance for office hours. All times are in Japan Standard Time (JST).

A note on language: sessions run primarily in English, with some in Japanese (marked on the agenda). Live simultaneous interpretation is available in both directions throughout the event. Office hours are held in English.

08:00 – 09:00
Check-in and breakfast

09:00 – 10:00
Opening keynote · Main stage · Angela Jiang (Anthropic), Cat Wu (Anthropic), Dianne Penn (Anthropic), Katelyn Lesse (Anthropic)

10:00 – 10:30
Morning break

10:30 – 11:00
What's new in Claude Code · Main stage · Charmaine Lee (Anthropic)
Memory and dreaming for self-learning agents · Breakout stage · Mahesh Murag (Anthropic)

10:30 – 11:15
Picking the right model · Workshop · Rodrigo Olivares (Anthropic)

11:15 – 11:45
The expanding toolkit · Breakout stage · Jake Dejno (Anthropic)

11:30 – 12:15
Beyond the basics with Claude Code · Workshop · Sosuke Suzuki (Anthropic)

12:00 – 12:30
How to get to production faster with Claude Managed Agents · Main stage · Jess Yan (Anthropic), Michael Cohen (Anthropic), Yusuke Kaji (Rakuten Group, Inc.)
From "AI-assisted" to "AI-delegated": Redesigning the development process to standardize AI across the org · Breakout stage, presented in Japanese · Kohei Noguchi (CyberAgent, Inc. / MG-DX Inc.)

12:30 – 14:00
Lunch

12:30 – 13:15
Stop babysitting your agents · Workshop · Sid Bidasaria (Anthropic)

13:30 – 14:15
AI with Claude on AWS: From code to orchestration · Workshop, presented in Japanese · Kazuya Iwami (AWS)

13:50 – 14:20
Rakuten's AI-nization: Autonomy × empowerment · Main stage, presented in Japanese · Yusuke Kaji (Rakuten Group, Inc.)
The thinking lever · Breakout stage · Donny Greenberg (Anthropic)

14:30 – 15:15

14:35 – 15:05
Building an AI-native engineering organization at Mizuho · Main stage, presented in Japanese · Kentaro Someya (Mizuho Financial Group, Inc.), Tatsuto Fujii (Mizuho Financial Group, Inc.)
Running an AI-native engineering org · Breakout stage · Fiona Fung (Anthropic)

15:20 – 15:50
The capability curve · Main stage · Theo Chu (Anthropic)
Rebuilding SaaS for AI: Where the done-for-you experience finally began · Breakout stage, presented in Japanese · Ryu Yokoji (freee K.K.)

15:30 – 16:15
Build AI agents using Claude in Microsoft Foundry · Workshop, presented in Japanese · Madoka Chiyoda (Microsoft), Nobu Tanahashi (Microsoft)

16:05 – 16:35
How NRI picks models with business-task benchmarks: A continuous eval loop for enterprise adoption · Main stage, presented in Japanese · Yuki Kitamura (Nomura Research Institute, Ltd.)
Building with Claude on Google Cloud · Breakout stage, presented in Japanese · Ivan Nardini (Google Cloud), Kaz Sato (Google Cloud)

16:30 – 17:15
Build a proactive agent workflow with Claude Code · Workshop · Ash Prabaker (Anthropic), Christian Ryan (Anthropic)

16:50 – 17:20
Getting more out of the Claude Platform · Main stage · Brad Abrams (Anthropic), Rod Howarth (Anthropic)
Toward human-on-the-loop: How Mercari is transforming our software development into AI-native · Breakout stage, presented in Japanese · Yu Nakai (Mercari, Inc.)

17:30 – 18:15
The prompting playbook · Workshop · Hannah Moran (Anthropic)

17:35 – 18:05
The democratization of software development, and the future of the Japanese community · Main stage, presented in Japanese · Junichiro Tsuji (Anthropic)

18:00 – 20:00
Evening reception

Keynotes, demos, and conversations with the teams behind Claude. Recorded at Code w/ Claude 2026 Tokyo and ready to replay.

Building with Claude on Google Cloud | Session | Code w/ Claude 2026