In 45 minutes, you'll stand up Claude Code on Amazon Bedrock, teach it your team's conventions with CLAUDE.md, and turn your everyday workflows into reusable agent skills. You'll leave with a working agentic dev environment on Bedrock, tuned to your team.
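
As a rough picture of those three steps, here is a minimal sketch that scaffolds the matching files in a project. It is not the workshop's material. It assumes Claude Code reads project settings from `.claude/settings.json`, uses Bedrock when `CLAUDE_CODE_USE_BEDROCK=1` and `AWS_REGION` are set, and finds project skills at `.claude/skills/<name>/SKILL.md`; check these against the current docs. The `scaffold` helper, the `release-notes` skill, the sample conventions, and the `ap-northeast-1` region are hypothetical. AWS credentials and Bedrock model access must be set up separately.

```python
import json
import tempfile
from pathlib import Path

# Hypothetical team conventions; replace with your own.
CLAUDE_MD = """# Team conventions
- Run the test suite before proposing a commit.
- Keep each pull request focused on a single change.
"""

# Hypothetical skill: YAML frontmatter (name, description), then instructions.
SKILL_MD = """---
name: release-notes
description: Draft release notes from recent commits. Use when preparing a release.
---
Group commits into features, fixes, and chores, with one line per change.
"""


def scaffold(root: Path, region: str) -> list[Path]:
    """Hypothetical helper: create any missing files and return the paths written."""
    # Assumption: these environment variables route Claude Code through Bedrock.
    settings = {"env": {"CLAUDE_CODE_USE_BEDROCK": "1", "AWS_REGION": region}}
    # Assumption: these are the project-level locations Claude Code reads.
    files = {
        ".claude/settings.json": json.dumps(settings, indent=2) + "\n",
        "CLAUDE.md": CLAUDE_MD,
        ".claude/skills/release-notes/SKILL.md": SKILL_MD,
    }
    written = []
    for relative, text in files.items():
        path = root / relative
        if path.exists():
            continue  # Never overwrite a file the team already has.
        path.parent.mkdir(parents=True, exist_ok=True)
        path.write_text(text, encoding="utf-8")
        written.append(path)
    return written


if __name__ == "__main__":
    # Dry run in a throwaway directory; the region is a placeholder.
    with tempfile.TemporaryDirectory() as tmp:
        for created in scaffold(Path(tmp), "ap-northeast-1"):
            print(created.relative_to(tmp))
```

All three files live in the repository, so committing them is one way to give the whole team the same setup.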

Demos and office hours run all day. Drop by for a demo between sessions, and sign up in advance for office hours. All times are in Japan Standard Time (JST).

A note on language: sessions run primarily in English, with some in Japanese (marked on the agenda). Live simultaneous interpretation is available in both directions throughout the event. Office hours are held in English.

08:00 – 09:00
Check-in and breakfast
09:00 – 10:00
Opening keynote · (Main stage) · Angela Jiang, Anthropic; Cat Wu, Anthropic; Dianne Penn, Anthropic; Katelyn Lesse, Anthropic
10:00 – 10:30
Morning break
10:30 – 11:00
What's new in Claude Code · (Main stage) · Charmaine Lee, Anthropic
Memory and dreaming for self-learning agents · (Breakout stage) · Mahesh Murag, Anthropic
10:30 – 11:15
Picking the right model · (Workshop) · Rodrigo Olivares, Anthropic
11:15 – 11:45
The expanding toolkit · (Breakout stage) · Jake Dejno, Anthropic
11:30 – 12:15
Beyond the basics with Claude Code · (Workshop) · Sosuke Suzuki, Anthropic
12:00 – 12:30
How to get to production faster with Claude Managed Agents · (Main stage) · Jess Yan, Anthropic; Michael Cohen, Anthropic; Yusuke Kaji, Rakuten Group, Inc.
From "AI-assisted" to "AI-delegated": Redesigning the development process to standardize AI across the org · (Breakout stage // presented in Japanese) · Kohei Noguchi, CyberAgent, Inc. / MG-DX Inc.
12:30 – 14:00
Lunch
12:30 – 13:15
Stop babysitting your agents · (Workshop) · Sid Bidasaria, Anthropic
13:30 – 14:15
AI with Claude on AWS: From code to orchestration · (Workshop // presented in Japanese) · Kazuya Iwami, AWS
13:50 – 14:20
Rakuten's AI-nization: Autonomy × empowerment · (Main stage // presented in Japanese) · Yusuke Kaji, Rakuten Group, Inc.
The thinking lever · (Breakout stage) · Donny Greenberg, Anthropic
14:30 – 15:15
14:35 – 15:05
Building an AI-native engineering organization at Mizuho · (Main stage // presented in Japanese) · Kentaro Someya, Mizuho Financial Group, Inc.; Tatsuto Fujii, Mizuho Financial Group, Inc.
Running an AI-native engineering org · (Breakout stage) · Fiona Fung, Anthropic
15:20 – 15:50
The capability curve · (Main stage) · Theo Chu, Anthropic
Rebuilding SaaS for AI: Where the done-for-you experience finally began · (Breakout stage // presented in Japanese) · Ryu Yokoji, freee K.K.
15:30 – 16:15
Build AI agents using Claude in Microsoft Foundry · (Workshop // presented in Japanese) · Madoka Chiyoda, Microsoft; Nobu Tanahashi, Microsoft
16:05 – 16:35
How NRI picks models with business-task benchmarks: A continuous eval loop for enterprise adoption · (Main stage // presented in Japanese) · Yuki Kitamura, Nomura Research Institute, Ltd.
Building with Claude on Google Cloud · (Breakout stage // presented in Japanese) · Ivan Nardini, Google Cloud; Kaz Sato, Google Cloud
16:30 – 17:15
Build a proactive agent workflow with Claude Code · (Workshop) · Ash Prabaker, Anthropic; Christian Ryan, Anthropic
16:50 – 17:20
Getting more out of the Claude Platform · (Main stage) · Brad Abrams, Anthropic; Rod Howarth, Anthropic
Toward human-on-the-loop: How Mercari is transforming our software development into AI-native · (Breakout stage // presented in Japanese) · Yu Nakai, Mercari, Inc.
17:30 – 18:15
The prompting playbook · (Workshop) · Hannah Moran, Anthropic
17:35 – 18:05
The democratization of software development, and the future of the Japanese community · (Main stage // presented in Japanese) · Junichiro Tsuji, Anthropic
18:00 – 20:00
Evening reception

Keynotes, demos, and conversations with the teams behind Claude. Recorded at Code w/ Claude 2026 Tokyo and ready to replay.