CyberAgent has driven the adoption of AI agents, including Claude Code, across the organization without top-down mandates, preserving a culture where engineers choose for themselves. In this session, the tech lead of MG-DX shares how the team redesigned its development process with AI as the default assumption, the agent and workflow architecture it built to move from "using AI" to "delegating to AI," and how those changes show up in the metrics.

Demos and office hours run all day. Drop by for a demo between sessions, and sign up in advance for office hours. All times are in Japan Standard Time (JST).

A note on language: sessions run primarily in English, with some in Japanese (marked on the agenda). Live simultaneous interpretation is available in both directions throughout the event. Office hours are held in English.

08:00 – 09:00
Check-in and breakfast
09:00 – 10:00
Opening keynote · (Main stage) · Angela Jiang (Anthropic), Cat Wu (Anthropic), Dianne Penn (Anthropic), Katelyn Lesse (Anthropic)
10:00 – 10:30
Morning break
10:30 – 11:00
What's new in Claude Code · (Main stage) · Charmaine Lee (Anthropic)
Memory and dreaming for self-learning agents · (Breakout stage) · Mahesh Murag (Anthropic)
10:30 – 11:15
Picking the right model · (Workshop) · Rodrigo Olivares (Anthropic)
11:15 – 11:45
The expanding toolkit · (Breakout stage) · Jake Dejno (Anthropic)
11:30 – 12:15
Beyond the basics with Claude Code · (Workshop) · Sosuke Suzuki (Anthropic)
12:00 – 12:30
How to get to production faster with Claude Managed Agents · (Main stage) · Jess Yan (Anthropic), Michael Cohen (Anthropic), Yusuke Kaji (Rakuten Group, Inc.)
From "AI-assisted" to "AI-delegated": Redesigning the development process to standardize AI across the org · (Breakout stage, presented in Japanese) · Kohei Noguchi (CyberAgent, Inc. / MG-DX Inc.)
12:30 – 14:00
Lunch
12:30 – 13:15
Stop babysitting your agents · (Workshop) · Sid Bidasaria (Anthropic)
13:30 – 14:15
AI with Claude on AWS: From code to orchestration · (Workshop, presented in Japanese) · Kazuya Iwami (AWS)
13:50 – 14:20
Rakuten's AI-nization: Autonomy × empowerment · (Main stage, presented in Japanese) · Yusuke Kaji (Rakuten Group, Inc.)
The thinking lever · (Breakout stage) · Donny Greenberg (Anthropic)
14:30 – 15:15
14:35 – 15:05
Building an AI-native engineering organization at Mizuho · (Main stage, presented in Japanese) · Kentaro Someya (Mizuho Financial Group, Inc.), Tatsuto Fujii (Mizuho Financial Group, Inc.)
Running an AI-native engineering org · (Breakout stage) · Fiona Fung (Anthropic)
15:20 – 15:50
The capability curve · (Main stage) · Theo Chu (Anthropic)
Rebuilding SaaS for AI: Where the done-for-you experience finally began · (Breakout stage, presented in Japanese) · Ryu Yokoji (freee K.K.)
15:30 – 16:15
Build AI agents using Claude in Microsoft Foundry · (Workshop, presented in Japanese) · Madoka Chiyoda (Microsoft), Nobu Tanahashi (Microsoft)
16:05 – 16:35
How NRI picks models with business-task benchmarks: A continuous eval loop for enterprise adoption · (Main stage, presented in Japanese) · Yuki Kitamura (Nomura Research Institute, Ltd.)
Building with Claude on Google Cloud · (Breakout stage, presented in Japanese) · Ivan Nardini (Google Cloud), Kaz Sato (Google Cloud)
16:30 – 17:15
Build a proactive agent workflow with Claude Code · (Workshop) · Ash Prabaker (Anthropic), Christian Ryan (Anthropic)
16:50 – 17:20
Getting more out of the Claude Platform · (Main stage) · Brad Abrams (Anthropic), Rod Howarth (Anthropic)
Toward human-on-the-loop: How Mercari is transforming our software development into AI-native · (Breakout stage, presented in Japanese) · Yu Nakai (Mercari, Inc.)
17:30 – 18:15
The prompting playbook · (Workshop) · Hannah Moran (Anthropic)
17:35 – 18:05
The democratization of software development, and the future of the Japanese community · (Main stage, presented in Japanese) · Junichiro Tsuji (Anthropic)
18:00 – 20:00
Evening reception

Keynotes, demos, and conversations with the teams behind Claude. Recorded at Code w/ Claude 2026 Tokyo and ready to replay.