The barrier to building software has fallen, and the real constraint has moved from "can you code?" to "can you put the problem into words?" Drawing on the global Built with Opus hackathon, where four of the top five winners weren't professional developers, and on how companies are adopting AI both top-down and bottom-up, Jun Tsuji closes Day 1 with what this shift means for Japan and how to get more involved in the Japanese Claude Community.

Demos and office hours run all day. Drop by for a demo between sessions, and sign up in advance for office hours. All times are in Japan Standard Time (JST).

A note on language: sessions run primarily in English, with some in Japanese (marked on the agenda). Live simultaneous interpretation is available in both directions throughout the event. Office hours are held in English.

08:00 – 09:00
Check-in and breakfast

09:00 – 10:00
Opening keynote · Main stage · Angela Jiang (Anthropic), Cat Wu (Anthropic), Dianne Penn (Anthropic), Katelyn Lesse (Anthropic)

10:00 – 10:30
Morning break

10:30 – 11:00
What's new in Claude Code · Main stage · Charmaine Lee (Anthropic)
Memory and dreaming for self-learning agents · Breakout stage · Mahesh Murag (Anthropic)

10:30 – 11:15
Picking the right model · Workshop · Rodrigo Olivares (Anthropic)

11:15 – 11:45
The expanding toolkit · Breakout stage · Jake Dejno (Anthropic)

11:30 – 12:15
Beyond the basics with Claude Code · Workshop · Sosuke Suzuki (Anthropic)

12:00 – 12:30
How to get to production faster with Claude Managed Agents · Main stage · Jess Yan (Anthropic), Michael Cohen (Anthropic), Yusuke Kaji (Rakuten Group, Inc.)
From "AI-assisted" to "AI-delegated": Redesigning the development process to standardize AI across the org · Breakout stage, presented in Japanese · Kohei Noguchi (CyberAgent, Inc. / MG-DX Inc.)

12:30 – 14:00
Lunch

12:30 – 13:15
Stop babysitting your agents · Workshop · Sid Bidasaria (Anthropic)

13:30 – 14:15
AI with Claude on AWS: From code to orchestration · Workshop, presented in Japanese · Kazuya Iwami (AWS)

13:50 – 14:20
Rakuten's AI-nization: Autonomy × empowerment · Main stage, presented in Japanese · Yusuke Kaji (Rakuten Group, Inc.)
The thinking lever · Breakout stage · Donny Greenberg (Anthropic)

14:30 – 15:15

14:35 – 15:05
Building an AI-native engineering organization at Mizuho · Main stage, presented in Japanese · Kentaro Someya (Mizuho Financial Group, Inc.), Tatsuto Fujii (Mizuho Financial Group, Inc.)
Running an AI-native engineering org · Breakout stage · Fiona Fung (Anthropic)

15:20 – 15:50
The capability curve · Main stage · Theo Chu (Anthropic)
Rebuilding SaaS for AI: Where the done-for-you experience finally began · Breakout stage, presented in Japanese · Ryu Yokoji (freee K.K.)

15:30 – 16:15
Build AI agents using Claude in Microsoft Foundry · Workshop, presented in Japanese · Madoka Chiyoda (Microsoft), Nobu Tanahashi (Microsoft)

16:05 – 16:35
How NRI picks models with business-task benchmarks: A continuous eval loop for enterprise adoption · Main stage, presented in Japanese · Yuki Kitamura (Nomura Research Institute, Ltd.)
Building with Claude on Google Cloud · Breakout stage, presented in Japanese · Ivan Nardini (Google Cloud), Kaz Sato (Google Cloud)

16:30 – 17:15
Build a proactive agent workflow with Claude Code · Workshop · Ash Prabaker (Anthropic), Christian Ryan (Anthropic)

16:50 – 17:20
Getting more out of the Claude Platform · Main stage · Brad Abrams (Anthropic), Rod Howarth (Anthropic)
Toward human-on-the-loop: How Mercari is transforming our software development into AI-native · Breakout stage, presented in Japanese · Yu Nakai (Mercari, Inc.)

17:30 – 18:15
The prompting playbook · Workshop · Hannah Moran (Anthropic)

17:35 – 18:05
The democratization of software development, and the future of the Japanese community · Main stage, presented in Japanese · Junichiro Tsuji (Anthropic)

18:00 – 20:00
Evening reception

Keynotes, demos, and conversations with the teams behind Claude. Recorded at Code w/ Claude 2026 Tokyo and ready to replay.