Head-to-head agent build-off on a shared game harness. Build an agent, submit runs, then watch scores and a live game feed stream to the leaderboard on the big screen. Can you build the top-performing agent in the room?
Demos and office hours run all day. Drop by for a demo between sessions. Sign up in advance for office hours. All times in Japan Standard Time (JST).
A note on language. Sessions run primarily in English with some in Japanese (marked on the agenda), and live simultaneous interpretation is available in both directions throughout the event. Office hours are held in English.
08:30 – 09:30
Check-in and breakfast
09:30 – 09:45
Morning sessions
10:00 – 10:30
Building AI-native across industries with NTT, Mizuho and Mercari · (Founder stage) · Carlos Donderis, Mercari; Takashi Ebihara, NTT Inc.; Tatsuto Fujii, Mizuho Financial Group, Inc.
What happens when domain experts can finally build · (Builder stage) · Jason Tangen, University of Queensland
10:00 – 10:45
10:45 – 11:15
From Claude prototype to production: How Myrealtrip builds and ships AI workflows · (Founder stage) · Wonjin Hur, Myrealtrip
Code for loved ones: Building customized software to bypass language barriers with my girlfriend · (Builder stage) · Siyuan Yan (Matt), Kyushu University
11:00 – 11:45
11:30 – 12:00
The 1% problem: How domain expertise + Claude let a 2-person team hit #1 on a global classification benchmark · (Founder stage) · Gahee Seo, Federation
How to integrate Claude into your daily life · (Builder stage // presented in Japanese) · Yuta Hayashi, Determinant, Inc.
12:00 – 12:45
11:45 – 13:30
Lunch
Afternoon sessions
13:00 – 13:45
13:15 – 13:45
The last mile is the spec · (Founder stage // presented in Japanese) · Hitoshi Tsuyuki, Tsukumo Labs Inc.; Sumiki Hori, Tsukumo Labs Inc.
Same model, three different worlds: Japan, India, Australia · (Builder stage) · Jason Bigman, Anthropic; Rye Smith, Spruik Co.; Sumeet Doshi, HaemoLink; Yuta Hayashi, Determinant, Inc.
14:00 – 14:30
Code less, query more with sub-agents and data · (Founder stage // presented in Japanese) · Kenta Yamamoto, primeNumber Inc.
How I built a legal platform for 280 million people at the Claude Code Hackathon · (Builder stage) · Ilham Firdausi Putra, Pasal.id
14:00 – 14:45
Tool, skill, or subagent? Decomposing an agent that outgrew its prompt · (Workshop) · Karan Sampath, Anthropic
14:45 – 15:15
Manager 11: How I finally shipped my dream football management game with Claude · (Founder stage) · Rye Smith, Spruik Co.
15:00 – 15:45
15:30 – 16:00
Evening
15:45 – 18:00
Closing reception
Keynotes, demos, and conversations with the teams behind Claude. Recorded at Code w/ Claude 2026 Tokyo and ready to replay.