Every time you close a session, your agent loses everything it learned. In this workshop, you'll wire persistent memory onto a Claude agent and then use Dreaming to batch-consolidate past transcripts into structured recall. By the end of the 45 minutes, you'll have an agent that remembers across sessions and you'll know how to set this up for your own agents.
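The pattern behind the workshop (persist each session, then consolidate past transcripts in a batch) can be sketched in a few lines. This is a toy illustration, not Claude's memory API or Dreaming itself: `FileMemory`, its methods, the on-disk layout, and the `REMEMBER key=value` convention are all hypothetical, and a simple string-matching rule stands in for whatever consolidation logic Dreaming actually uses.

```python
import json
import tempfile
from pathlib import Path


class FileMemory:
    """Hypothetical store, not an Anthropic API. State lives on disk, so it outlives a session."""

    def __init__(self, root):
        self.transcripts = Path(root) / "transcripts"
        self.transcripts.mkdir(parents=True, exist_ok=True)
        self.recall_path = Path(root) / "recall.json"

    def save_transcript(self, session_id, lines):
        # Zero-padded ids make filename order match session order.
        path = self.transcripts / f"{session_id:04d}.json"
        path.write_text(json.dumps(lines))

    def consolidate(self):
        # Batch pass over every saved transcript, oldest first.
        # Assumption: facts are tagged "REMEMBER key=value" and later sessions win.
        facts = {}
        for path in sorted(self.transcripts.glob("*.json")):
            for line in json.loads(path.read_text()):
                if line.startswith("REMEMBER ") and "=" in line:
                    key, value = line[len("REMEMBER "):].split("=", 1)
                    facts[key.strip()] = value.strip()
        self.recall_path.write_text(json.dumps(facts))
        return facts

    def recall(self):
        # A new session reads the compact summary instead of the raw transcripts.
        if not self.recall_path.exists():
            return {}
        return json.loads(self.recall_path.read_text())


with tempfile.TemporaryDirectory() as root:
    memory = FileMemory(root)
    memory.save_transcript(1, ["hi", "REMEMBER timezone=UTC", "REMEMBER editor=vim"])
    memory.save_transcript(2, ["REMEMBER timezone=JST"])
    memory.consolidate()

    # A fresh instance stands in for a new session.
    recalled = FileMemory(root).recall()
    print(recalled)  # {'timezone': 'JST', 'editor': 'vim'}
```

Keeping the raw transcripts separate from the consolidated summary means the batch step can be rerun with a different rule without losing history.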

Demos and office hours run all day. Drop by for a demo between sessions. Sign up in advance for office hours. All times in Japan Standard Time (JST).

A note on language. Sessions run primarily in English with some in Japanese (marked on the agenda), and live simultaneous interpretation is available in both directions throughout the event. Office hours are held in English.

08:30 – 09:30
Check-in and breakfast
09:30 – 09:45
Community general session · (Founder stage) · Boris Cherny, Anthropic
10:00 – 10:30
Building AI-native across industries with NTT, Mizuho and Mercari · (Founder stage) · Carlos Donderis, Mercari; Takashi Ebihara, NTT Inc; Tatsuto Fujii, Mizuho Financial Group, Inc.
What happens when domain experts can finally build · (Builder stage) · Jason Tangen, University of Queensland
10:00 – 10:45
How we Claude Code · (Workshop) · Jason Schwartz, Anthropic
11:00 – 11:45
Ship your first Managed Agent · (Workshop) · Koki Yoshida, Anthropic
11:30 – 12:00
How to integrate Claude into your daily life · (Builder stage // presented in Japanese) · Yuta Hayashi, Determinant, Inc.
11:45 – 13:30
Lunch
12:00 – 12:45
Agents that remember · (Workshop) · Sam Jiang, Anthropic
13:00 – 13:45
13:15 – 13:45
The last mile is the spec · (Founder stage // presented in Japanese) · Hitoshi Tsuyuki, Tsukumo Labs Inc.; Sumiki Hori, Tsukumo Labs Inc.
Same model, three different worlds: Japan, India, Australia · (Builder stage) · Jason Bigman, Anthropic; Rye Smith, Spruik Co.; Sumeet Doshi, HaemoLink; Yuta Hayashi, Determinant, Inc.
14:00 – 14:30
Code less, query more with sub-agents and data · (Founder stage // presented in Japanese) · Kenta Yamamoto, primeNumber Inc.
14:00 – 14:45
14:45 – 15:15
15:00 – 15:45
Agent Battle: Mine the most diamonds in 45 minutes · (Workshop) · Liam Plambeck, Anthropic
15:30 – 16:00
Rewriting Bun in Rust · (Founder stage) · Jarred Sumner, Anthropic
15:45 – 18:00
Closing reception

Keynotes, demos, and conversations with the teams behind Claude. Recorded at Code w/ Claude 2026 Tokyo and ready to replay.