Leaders from NTT, Mizuho, and Mercari compare what building AI-native looks like across telecommunications, banking, and consumer commerce. The conversation covers where each company placed its first serious bet, what it took to get from pilots to production, and which bets come next.

Demos and office hours run all day. Drop by for a demo between sessions, and sign up in advance for office hours. All times are in Japan Standard Time (JST).

A note on language: sessions run primarily in English, with some in Japanese (marked on the agenda), and live simultaneous interpretation is available in both directions throughout the event. Office hours are held in English.

08:30 – 09:30
Check-in and breakfast
09:30 – 09:45
Community general session · (Founder stage) · Boris Cherny, Anthropic
10:00 – 10:30
Building AI-native across industries with NTT, Mizuho and Mercari · (Founder stage) · Carlos Donderis, Mercari; Takashi Ebihara, NTT Inc; Tatsuto Fujii, Mizuho Financial Group, Inc.
What happens when domain experts can finally build · (Builder stage) · Jason Tangen, University of Queensland
10:00 – 10:45
How we Claude Code · (Workshop) · Jason Schwartz, Anthropic
11:00 – 11:45
Ship your first Managed Agent · (Workshop) · Koki Yoshida, Anthropic
11:30 – 12:00
How to integrate Claude into your daily life · (Builder stage // presented in Japanese) · Yuta Hayashi, Determinant, Inc.
11:45 – 13:30
Lunch
12:00 – 12:45
Agents that remember · (Workshop) · Sam Jiang, Anthropic
13:00 – 13:45
13:15 – 13:45
The last mile is the spec · (Founder stage // presented in Japanese) · Hitoshi Tsuyuki, Tsukumo Labs Inc.; Sumiki Hori, Tsukumo Labs Inc.
Same model, three different worlds: Japan, India, Australia · (Builder stage) · Jason Bigman, Anthropic; Rye Smith, Spruik Co.; Sumeet Doshi, HaemoLink; Yuta Hayashi, Determinant, Inc.
14:00 – 14:30
Code less, query more with sub-agents and data · (Founder stage // presented in Japanese) · Kenta Yamamoto, primeNumber Inc.
14:00 – 14:45
14:45 – 15:15
15:00 – 15:45
Agent Battle: Mine the most diamonds in 45 minutes · (Workshop) · Liam Plambeck, Anthropic
15:30 – 16:00
Rewriting Bun in Rust · (Founder stage) · Jarred Sumner, Anthropic
15:45 – 18:00
Closing reception

Keynotes, demos, and conversations with the teams behind Claude. Recorded at Code w/ Claude 2026 Tokyo and ready to replay.