Every minute a doctor can't find blood, a life is at risk. Sumeet will share how he went from seeing this crisis to shipping HaemoLink, a mobile app now in active pilot with doctors, completely solo, with Claude as his build partner.

Demos and office hours run all day. Drop by for a demo between sessions. Sign up in advance for office hours. All times in Japan Standard Time (JST).

A note on language. Sessions run primarily in English with some in Japanese (marked on the agenda), and live simultaneous interpretation is available in both directions throughout the event. Office hours are held in English.

08:30 – 09:30
Check-in and breakfast
09:30 – 09:45
Community general session · Founder stage · Boris Cherny (Anthropic)
10:00 – 10:30
Building AI-native across industries with NTT, Mizuho and Mercari · Founder stage · Carlos Donderis (Mercari), Takashi Ebihara (NTT Inc), Tatsuto Fujii (Mizuho Financial Group, Inc.)
What happens when domain experts can finally build · Builder stage · Jason Tangen (University of Queensland)
10:00 – 10:45
How we Claude Code · Workshop · Jason Schwartz (Anthropic)
11:00 – 11:45
Ship your first Managed Agent · Workshop · Koki Yoshida (Anthropic)
11:30 – 12:00
How to integrate Claude into your daily life · Builder stage, presented in Japanese · Yuta Hayashi (Determinant, Inc.)
12:00 – 12:45
Agents that remember · Workshop · Sam Jiang (Anthropic)
11:45 – 13:30
Lunch
13:00 – 13:45
13:15 – 13:45
The last mile is the spec · Founder stage, presented in Japanese · Hitoshi Tsuyuki (Tsukumo Labs Inc.), Sumiki Hori (Tsukumo Labs Inc.)
Same model, three different worlds: Japan, India, Australia · Builder stage · Jason Bigman (Anthropic), Rye Smith (Spruik Co.), Sumeet Doshi (HaemoLink), Yuta Hayashi (Determinant, Inc.)
14:00 – 14:30
Code less, query more with sub-agents and data · Founder stage, presented in Japanese · Kenta Yamamoto (primeNumber Inc.)
14:00 – 14:45
14:45 – 15:15
15:00 – 15:45
Agent Battle: Mine the most diamonds in 45 minutes · Workshop · Liam Plambeck (Anthropic)
15:30 – 16:00
Rewriting Bun in Rust · Founder stage · Jarred Sumner (Anthropic)
15:45 – 18:00
Closing reception

Keynotes, demos, and conversations with the teams behind Claude. Recorded at Code w/ Claude 2026 Tokyo and ready to replay.