How a solo builder used Claude to create an app that lets him and his girlfriend bypass language barriers and learn each other's languages.
Demos and office hours run all day. Drop by for a demo between sessions. Sign up in advance for office hours. All times in Japan Standard Time (JST).
A note on language. Sessions run primarily in English with some in Japanese (marked on the agenda), and live simultaneous interpretation is available in both directions throughout the event. Office hours are held in English.
08:30 – 09:30
Check-in and breakfast
09:30 – 09:45
Morning sessions
10:00 – 10:30
Building AI-native across industries with NTT, Mizuho and Mercari · (Founder stage) · Carlos Donderis, Mercari; Takashi Ebihara, NTT Inc; Tatsuto Fujii, Mizuho Financial Group, Inc.
What happens when domain experts can finally build · (Builder stage) · Jason Tangen, University of Queensland
10:00 – 10:45
10:45 – 11:15
From Claude prototype to production: How Myrealtrip builds and ships AI workflows · (Founder stage) · Wonjin Hur, Myrealtrip
Code for loved ones: Building customized software to bypass language barriers with my girlfriend · (Builder stage) · Siyuan Yan (Matt), Kyushu University
11:00 – 11:45
11:30 – 12:00
The 1% problem: How domain expertise + Claude let a 2-person team hit #1 on a global classification benchmark · (Founder stage) · Gahee Seo, Federation
How to integrate Claude into your daily life · (Builder stage // presented in Japanese) · Yuta Hayashi, Determinant, Inc.
12:00 – 12:45
11:45 – 13:30
Lunch
Afternoon sessions
13:00 – 13:45
13:15 – 13:45
The last mile is the spec · (Founder stage // presented in Japanese) · Hitoshi Tsuyuki, Tsukumo Labs Inc.; Sumiki Hori, Tsukumo Labs Inc.
Same model, three different worlds: Japan, India, Australia · (Builder stage) · Jason Bigman, Anthropic; Rye Smith, Spruik Co.; Sumeet Doshi, HaemoLink; Yuta Hayashi, Determinant, Inc.
14:00 – 14:30
Code less, query more with sub-agents and data · (Founder stage // presented in Japanese) · Kenta Yamamoto, primeNumber Inc.
How I built a legal platform for 280 million people at the Claude Code Hackathon · (Builder stage) · Ilham Firdausi Putra, Pasal.id
14:00 – 14:45
Tool, skill, or subagent? Decomposing an agent that outgrew its prompt · (Workshop) · Karan Sampath, Anthropic
14:45 – 15:15
Manager 11: How I finally shipped my dream football management game with Claude · (Founder stage) · Rye Smith, Spruik Co.
15:00 – 15:45
15:30 – 16:00
Evening
15:45 – 18:00
Closing reception
Keynotes, demos, and conversations with the teams behind Claude. Recorded at Code w/ Claude 2026 Tokyo and ready to replay.