Kenta Yamamoto, Chief Innovation Officer and Co-Founder at primeNumber, has an engineering background but, as a business lead, no time to write code. He went all in on Claude Code sub-agents for 30 days and found that the real unlock wasn't the agent but the data layer feeding it. He shares an Orchestrator + Sub-agent pattern that scales beyond coding, plus an honest log of wins and misses.

Demos and office hours run all day. Drop by for a demo between sessions, and sign up in advance for office hours. All times are in Japan Standard Time (JST).

A note on language. Sessions run primarily in English with some in Japanese (marked on the agenda), and live simultaneous interpretation is available in both directions throughout the event. Office hours are held in English.

08:30 – 09:30
Check-in and breakfast

09:30 – 09:45
Community general session · (Founder stage) · Boris Cherny, Anthropic

10:00 – 10:30
Building AI-native across industries with NTT, Mizuho and Mercari · (Founder stage) · Carlos Donderis, Mercari; Takashi Ebihara, NTT Inc; Tatsuto Fujii, Mizuho Financial Group, Inc.
What happens when domain experts can finally build · (Builder stage) · Jason Tangen, University of Queensland

10:00 – 10:45
How we Claude Code · (Workshop) · Jason Schwartz, Anthropic

11:00 – 11:45
Ship your first Managed Agent · (Workshop) · Koki Yoshida, Anthropic

11:30 – 12:00
How to integrate Claude into your daily life · (Builder stage // presented in Japanese) · Yuta Hayashi, Determinant, Inc.

12:00 – 12:45
Agents that remember · (Workshop) · Sam Jiang, Anthropic

11:45 – 13:30
Lunch

13:00 – 13:45

13:15 – 13:45
The last mile is the spec · (Founder stage // presented in Japanese) · Hitoshi Tsuyuki, Tsukumo Labs Inc.; Sumiki Hori, Tsukumo Labs Inc.
Same model, three different worlds: Japan, India, Australia · (Builder stage) · Jason Bigman, Anthropic; Rye Smith, Spruik Co.; Sumeet Doshi, HaemoLink; Yuta Hayashi, Determinant, Inc.

14:00 – 14:30
Code less, query more with sub-agents and data · (Founder stage // presented in Japanese) · Kenta Yamamoto, primeNumber Inc.

14:00 – 14:45

14:45 – 15:15

15:00 – 15:45
Agent Battle: Mine the most diamonds in 45 minutes · (Workshop) · Liam Plambeck, Anthropic

15:30 – 16:00
Rewriting Bun in Rust · (Founder stage) · Jarred Sumner, Anthropic

15:45 – 18:00
Closing reception

Keynotes, demos, and conversations with the teams behind Claude. Recorded at Code w/ Claude 2026 Tokyo and ready to replay.