A cognitive science professor with 20 years of research in expertise, decision-making, and learning used Claude Code to ship three production tools in six months. This talk is about what happens when deep domain knowledge meets AI-native tooling, and why the next wave of AI products will come from people who've spent decades understanding the problem.

Demos and office hours run all day. Drop by for a demo between sessions, and sign up in advance for office hours. All times are in Japan Standard Time (JST).

A note on language: sessions run primarily in English, with some in Japanese (marked on the agenda). Live simultaneous interpretation is available in both directions throughout the event. Office hours are held in English.

08:30 – 09:30
Check-in and breakfast

09:30 – 09:45
Community general session (Founder stage)
Boris Cherny · Anthropic

10:00 – 10:30
Building AI-native across industries with NTT, Mizuho and Mercari (Founder stage)
Carlos Donderis · Mercari
Takashi Ebihara · NTT Inc
Tatsuto Fujii · Mizuho Financial Group, Inc.

What happens when domain experts can finally build (Builder stage)
Jason Tangen · University of Queensland

10:00 – 10:45
How we Claude Code (Workshop)
Jason Schwartz · Anthropic

11:00 – 11:45
Ship your first Managed Agent (Workshop)
Koki Yoshida · Anthropic

11:30 – 12:00
How to integrate Claude into your daily life (Builder stage, presented in Japanese)
Yuta Hayashi · Determinant, Inc.

12:00 – 12:45
Agents that remember (Workshop)
Sam Jiang · Anthropic

11:45 – 13:30
Lunch

13:00 – 13:45

13:15 – 13:45
The last mile is the spec (Founder stage, presented in Japanese)
Hitoshi Tsuyuki · Tsukumo Labs Inc.
Sumiki Hori · Tsukumo Labs Inc.

Same model, three different worlds: Japan, India, Australia (Builder stage)
Jason Bigman · Anthropic
Rye Smith · Spruik Co.
Sumeet Doshi · HaemoLink
Yuta Hayashi · Determinant, Inc.

14:00 – 14:30
Code less, query more with sub-agents and data (Founder stage, presented in Japanese)
Kenta Yamamoto · primeNumber Inc.

14:00 – 14:45

14:45 – 15:15

15:00 – 15:45
Agent Battle: Mine the most diamonds in 45 minutes (Workshop)
Liam Plambeck · Anthropic

15:30 – 16:00
Rewriting Bun in Rust (Founder stage)
Jarred Sumner · Anthropic

15:45 – 18:00
Closing reception

Keynotes, demos, and conversations with the teams behind Claude. Recorded at Code w/ Claude 2026 Tokyo and ready to replay.