Built a rubric-driven, replayable eval system from real user projects that delivers quality, cost, latency, error, and token signals in under 6 hours per model change. It evolved into a development flywheel powered by real user dissatisfaction signals.
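A minimal sketch of what such a replay loop could look like, assuming each saved case is a prompt plus a rubric of pass/fail checks. This is not the speaker's system: `Case`, `Reply`, `replay`, `stub_model`, the sample cases, and the per-token price are all hypothetical names and values chosen for illustration.

```python
from dataclasses import dataclass
from typing import Callable


@dataclass(frozen=True)
class Case:
    """Hypothetical saved case: a user prompt plus its rubric checks."""
    prompt: str
    rubric: tuple[Callable[[str], bool], ...]


@dataclass(frozen=True)
class Reply:
    """Hypothetical model response with the usage data to track."""
    text: str
    tokens: int
    latency_s: float


def replay(cases: list[Case], model: Callable[[str], Reply],
           usd_per_token: float) -> dict[str, float]:
    """Run every case against one model and aggregate the five signals."""
    scores, latencies = [], []
    tokens = errors = 0
    for case in cases:
        try:
            reply = model(case.prompt)
        except Exception:
            # Assumption: a failed call counts as an error and scores zero.
            errors += 1
            scores.append(0.0)
            continue
        # Quality for a case is the fraction of rubric checks that pass.
        passed = sum(check(reply.text) for check in case.rubric)
        scores.append(passed / len(case.rubric))
        latencies.append(reply.latency_s)
        tokens += reply.tokens
    return {
        "quality": sum(scores) / len(cases),
        "cost_usd": tokens * usd_per_token,  # assumes one flat token price
        "latency_s": sum(latencies) / len(latencies) if latencies else 0.0,
        "error_rate": errors / len(cases),
        "tokens": tokens,
    }


def stub_model(prompt: str) -> Reply:
    """Hypothetical stand-in for a real model call."""
    if prompt == "trigger timeout":
        raise TimeoutError(prompt)
    return Reply(text=f"Done: {prompt}", tokens=100, latency_s=1.5)


# Hypothetical cases; a real suite would be captured from user projects.
cases = [
    Case("add a login form", (lambda t: "form" in t, lambda t: "password" in t)),
    Case("fix the date bug", (lambda t: "date" in t,)),
    Case("trigger timeout", (lambda t: "Done" in t,)),
]

report = replay(cases, stub_model, usd_per_token=0.00001)  # made-up price
print(report)
```

Because the cases are fixed, calling `replay` once per candidate model yields directly comparable reports. In this sketch, the flywheel step would amount to appending a new `Case` whenever a user signals dissatisfaction.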
Demos and office hours run all day. Drop by for a demo between sessions, and sign up in advance for office hours. All times are in Japan Standard Time (JST).
A note on language: sessions run primarily in English, with some in Japanese (marked on the agenda). Live simultaneous interpretation is available in both directions throughout the event. Office hours are held in English.
08:30 – 09:30
Check-in and breakfast
09:30 – 09:45
Morning sessions
10:00 – 10:30
Building AI-native across industries with NTT, Mizuho and Mercari (Founder stage) · Carlos Donderis, Mercari · Takashi Ebihara, NTT Inc · Tatsuto Fujii, Mizuho Financial Group, Inc.
What happens when domain experts can finally build (Builder stage) · Jason Tangen, University of Queensland
10:00 – 10:45
10:45 – 11:15
From Claude prototype to production: How Myrealtrip builds and ships AI workflows (Founder stage) · Wonjin Hur, Myrealtrip
Code for loved ones: Building customized software to bypass language barriers with my girlfriend (Builder stage) · Siyuan Yan (Matt), Kyushu University
11:00 – 11:45
11:30 – 12:00
The 1% problem: How domain expertise + Claude let a 2-person team hit #1 on a global classification benchmark (Founder stage) · Gahee Seo, Federation
How to integrate Claude into your daily life (Builder stage, presented in Japanese) · Yuta Hayashi, Determinant, Inc.
12:00 – 12:45
11:45 – 13:30
Lunch
Afternoon sessions
13:00 – 13:45
13:15 – 13:45
The last mile is the spec (Founder stage, presented in Japanese) · Hitoshi Tsuyuki, Tsukumo Labs Inc. · Sumiki Hori, Tsukumo Labs Inc.
Same model, three different worlds: Japan, India, Australia (Builder stage) · Jason Bigman, Anthropic · Rye Smith, Spruik Co. · Sumeet Doshi, HaemoLink · Yuta Hayashi, Determinant, Inc.
14:00 – 14:30
Code less, query more with sub-agents and data (Founder stage, presented in Japanese) · Kenta Yamamoto, primeNumber Inc.
How I built a legal platform for 280 million people at the Claude Code Hackathon (Builder stage) · Ilham Firdausi Putra, Pasal.id
14:00 – 14:45
Tool, skill, or subagent? Decomposing an agent that outgrew its prompt (Workshop) · Karan Sampath, Anthropic
14:45 – 15:15
Manager 11: How I finally shipped my dream football management game with Claude (Founder stage) · Rye Smith, Spruik Co.
15:00 – 15:45
15:30 – 16:00
Evening
15:45 – 18:00
Closing reception
Keynotes, demos, and conversations with the teams behind Claude. Recorded at Code w/ Claude 2026 Tokyo and ready to replay.