Federation's CEO & founder shares how a 2-person team building on Claude hit #1 on Alibaba's global HS (Harmonized System) classification benchmark. In trade compliance, one wrong answer costs millions, and domain expertise creates a moat that foundation models alone can't cross.

Demos and office hours run all day. Drop by for a demo between sessions. Sign up in advance for office hours. All times in Japan Standard Time (JST).

A note on language. Sessions run primarily in English with some in Japanese (marked on the agenda), and live simultaneous interpretation is available in both directions throughout the event. Office hours are held in English.

08:30 – 09:30
Check-in and breakfast

09:30 – 09:45
Community general session · (Founder stage) · Boris Cherny, Anthropic

10:00 – 10:30
Building AI-native across industries with NTT, Mizuho and Mercari · (Founder stage) · Carlos Donderis, Mercari; Takashi Ebihara, NTT Inc; Tatsuto Fujii, Mizuho Financial Group, Inc.
What happens when domain experts can finally build · (Builder stage) · Jason Tangen, University of Queensland

10:00 – 10:45
How we Claude Code · (Workshop) · Jason Schwartz, Anthropic

11:00 – 11:45
Ship your first Managed Agent · (Workshop) · Koki Yoshida, Anthropic

11:30 – 12:00
How to integrate Claude into your daily life · (Builder stage // presented in Japanese) · Yuta Hayashi, Determinant, Inc.

12:00 – 12:45
Agents that remember · (Workshop) · Sam Jiang, Anthropic

11:45 – 13:30
Lunch

13:00 – 13:45

13:15 – 13:45
The last mile is the spec · (Founder stage // presented in Japanese) · Hitoshi Tsuyuki, Tsukumo Labs Inc.; Sumiki Hori, Tsukumo Labs Inc.
Same model, three different worlds: Japan, India, Australia · (Builder stage) · Jason Bigman, Anthropic; Rye Smith, Spruik Co.; Sumeet Doshi, HaemoLink; Yuta Hayashi, Determinant, Inc.

14:00 – 14:30
Code less, query more with sub-agents and data · (Founder stage // presented in Japanese) · Kenta Yamamoto, primeNumber Inc.

14:00 – 14:45

14:45 – 15:15

15:00 – 15:45
Agent Battle: Mine the most diamonds in 45 minutes · (Workshop) · Liam Plambeck, Anthropic

15:30 – 16:00
Rewriting Bun in Rust · (Founder stage) · Jarred Sumner, Anthropic

15:45 – 18:00
Closing reception

Keynotes, demos, and conversations with the teams behind Claude. Recorded at Code w/ Claude 2026 Tokyo and ready to replay.

The 1% problem: How domain expertise + Claude let a 2-person team hit #1 on a global classification benchmark | Session | Code w/ Claude 2026