See how Anthropic engineers actually use Claude Code day to day. You'll configure a real repo the way we do internally, with project context files, custom commands, hooks, and subagents. Then you'll run the same task on a stock setup and on your tuned one, and see the difference for yourself.

Demos and office hours run all day. Drop by for a demo between sessions, and sign up in advance for office hours. All times are in Japan Standard Time (JST).

A note on language: sessions run primarily in English, with some in Japanese (marked on the agenda). Live simultaneous interpretation is available in both directions throughout the event. Office hours are held in English.

08:30 – 09:30
Check-in and breakfast
09:30 – 09:45
Community general session (Founder stage)
Boris Cherny · Anthropic
10:00 – 10:30
Building AI-native across industries with NTT, Mizuho and Mercari (Founder stage)
Carlos Donderis · Mercari
Takashi Ebihara · NTT Inc
Tatsuto Fujii · Mizuho Financial Group, Inc.
What happens when domain experts can finally build (Builder stage)
Jason Tangen · University of Queensland
10:00 – 10:45
How we Claude Code (Workshop)
Jason Schwartz · Anthropic
11:00 – 11:45
Ship your first Managed Agent (Workshop)
Koki Yoshida · Anthropic
11:30 – 12:00
How to integrate Claude into your daily life (Builder stage, presented in Japanese)
Yuta Hayashi · Determinant, Inc.
12:00 – 12:45
Agents that remember (Workshop)
Sam Jiang · Anthropic
11:45 – 13:30
Lunch
13:00 – 13:45
13:15 – 13:45
The last mile is the spec (Founder stage, presented in Japanese)
Hitoshi Tsuyuki · Tsukumo Labs Inc.
Sumiki Hori · Tsukumo Labs Inc.
Same model, three different worlds: Japan, India, Australia (Builder stage)
Jason Bigman · Anthropic
Rye Smith · Spruik Co.
Sumeet Doshi · HaemoLink
Yuta Hayashi · Determinant, Inc.
14:00 – 14:30
Code less, query more with sub-agents and data (Founder stage, presented in Japanese)
Kenta Yamamoto · primeNumber Inc.
14:00 – 14:45
14:45 – 15:15
15:00 – 15:45
Agent Battle: Mine the most diamonds in 45 minutes (Workshop)
Liam Plambeck · Anthropic
15:30 – 16:00
Rewriting Bun in Rust (Founder stage)
Jarred Sumner · Anthropic
15:45 – 18:00
Closing reception

Keynotes, demos, and conversations with the teams behind Claude. Recorded at Code w/ Claude 2026 Tokyo and ready to replay.