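I will talk about how far the product development process can be automated with Claude. I will share practical insights for getting past the anxiety caused by the flood of information in the AI era and putting that information to work on the product in front of you.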
Demos and office hours run all day. Drop by for a demo between sessions. Sign up in advance for office hours. All times in Japan Standard Time (JST).
A note on language. Sessions run primarily in English with some in Japanese (marked on the agenda), and live simultaneous interpretation is available in both directions throughout the event. Office hours are held in English.
08:30 – 09:30
Check-in and breakfast
09:30 – 09:45
Morning sessions
10:00 – 10:30
Building AI-native across industries with NTT, Mizuho and Mercari · (Founder stage) · Carlos Donderis, Mercari; Takashi Ebihara, NTT Inc; Tatsuto Fujii, Mizuho Financial Group, Inc.
What happens when domain experts can finally build · (Builder stage) · Jason Tangen, University of Queensland
10:00 – 10:45
10:45 – 11:15
From Claude prototype to production: How Myrealtrip builds and ships AI workflows · (Founder stage) · Wonjin Hur, Myrealtrip
Code for loved ones: Building customized software to bypass language barriers with my girlfriend · (Builder stage) · Siyuan Yan (Matt), Kyushu University
11:00 – 11:45
11:30 – 12:00
The 1% problem: How domain expertise + Claude let a 2-person team hit #1 on a global classification benchmark · (Founder stage) · Gahee Seo, Federation
How to integrate Claude into your daily life · (Builder stage // presented in Japanese) · Yuta Hayashi, Determinant, Inc.
12:00 – 12:45
11:45 – 13:30
Lunch
Afternoon sessions
13:00 – 13:45
13:15 – 13:45
The last mile is the spec · (Founder stage // presented in Japanese) · Hitoshi Tsuyuki, Tsukumo Labs Inc.; Sumiki Hori, Tsukumo Labs Inc.
Same model, three different worlds: Japan, India, Australia · (Builder stage) · Jason Bigman, Anthropic; Rye Smith, Spruik Co.; Sumeet Doshi, HaemoLink; Yuta Hayashi, Determinant, Inc.
14:00 – 14:30
Code less, query more with sub-agents and data · (Founder stage // presented in Japanese) · Kenta Yamamoto, primeNumber Inc.
How I built a legal platform for 280 million people at the Claude Code Hackathon · (Builder stage) · Ilham Firdausi Putra, Pasal.id
14:00 – 14:45
Tool, skill, or subagent? Decomposing an agent that outgrew its prompt · (Workshop) · Karan Sampath, Anthropic
14:45 – 15:15
Manager 11: How I finally shipped my dream football management game with Claude · (Founder stage) · Rye Smith, Spruik Co.
15:00 – 15:45
15:30 – 16:00
Evening
15:45 – 18:00
Closing reception
Keynotes, demos, and conversations with the teams behind Claude. Recorded at Code w/ Claude 2026 Tokyo and ready to replay.