How a solo developer used Claude Code to build a national legal platform for 280 million Indonesians in one week at the Claude Code Hackathon, going from idea to 1M+ structured articles and national press coverage.
Demos and office hours run all day. Drop by for a demo between sessions. Sign up in advance for office hours. All times in Japan Standard Time (JST).
A note on language. Sessions run primarily in English with some in Japanese (marked on the agenda), and live simultaneous interpretation is available in both directions throughout the event. Office hours are held in English.
08:30 – 09:30
Check-in and breakfast
09:30 – 09:45
Morning sessions
10:00 – 10:30
Building AI-native across industries with NTT, Mizuho and Mercari · (Founder stage) · Carlos Donderis, Mercari; Takashi Ebihara, NTT Inc; Tatsuto Fujii, Mizuho Financial Group, Inc.
What happens when domain experts can finally build · (Builder stage) · Jason Tangen, University of Queensland
10:00 – 10:45
10:45 – 11:15
From Claude prototype to production: How Myrealtrip builds and ships AI workflows · (Founder stage) · Wonjin Hur, Myrealtrip
Code for loved ones: Building customized software to bypass language barriers with my girlfriend · (Builder stage) · Siyuan Yan (Matt), Kyushu University
11:00 – 11:45
11:30 – 12:00
The 1% problem: How domain expertise + Claude let a 2-person team hit #1 on a global classification benchmark · (Founder stage) · Gahee Seo, Federation
How to integrate Claude into your daily life · (Builder stage // presented in Japanese) · Yuta Hayashi, Determinant, Inc.
12:00 – 12:45
11:45 – 13:30
Lunch
Afternoon sessions
13:00 – 13:45
13:15 – 13:45
The last mile is the spec · (Founder stage // presented in Japanese) · Hitoshi Tsuyuki, Tsukumo Labs Inc.; Sumiki Hori, Tsukumo Labs Inc.
Same model, three different worlds: Japan, India, Australia · (Builder stage) · Jason Bigman, Anthropic; Rye Smith, Spruik Co.; Sumeet Doshi, HaemoLink; Yuta Hayashi, Determinant, Inc.
14:00 – 14:30
Code less, query more with sub-agents and data · (Founder stage // presented in Japanese) · Kenta Yamamoto, primeNumber Inc.
How I built a legal platform for 280 million people at the Claude Code Hackathon · (Builder stage) · Ilham Firdausi Putra, Pasal.id
14:00 – 14:45
Tool, skill, or subagent? Decomposing an agent that outgrew its prompt · (Workshop) · Karan Sampath, Anthropic
14:45 – 15:15
Manager 11: How I finally shipped my dream football management game with Claude · (Founder stage) · Rye Smith, Spruik Co.
15:00 – 15:45
15:30 – 16:00
Evening
15:45 – 18:00
Closing reception
Keynotes, demos, and conversations with the teams behind Claude. Recorded at Code w/ Claude 2026 Tokyo and ready to replay.