Manager 11 is a football management game Rye Smith first dreamed up as a teenager and kept returning to for years, until Claude made it real. This is the honest story of how one founder used AI to build a complex, living game from vision to shipped product, covering the UI/UX decisions, the technical engine underneath, and what building with Claude actually feels like day to day.

Demos and office hours run all day. Drop by for a demo between sessions, and sign up in advance for office hours. All times are in Japan Standard Time (JST).

A note on language. Sessions run primarily in English, with some in Japanese (marked on the agenda). Live simultaneous interpretation is available in both directions throughout the event. Office hours are held in English.

08:30 – 09:30
Check-in and breakfast
09:30 – 09:45
Community general session · (Founder stage) · Boris Cherny, Anthropic
10:00 – 10:30
Building AI-native across industries with NTT, Mizuho and Mercari · (Founder stage) · Carlos Donderis, Mercari; Takashi Ebihara, NTT Inc; Tatsuto Fujii, Mizuho Financial Group, Inc.
What happens when domain experts can finally build · (Builder stage) · Jason Tangen, University of Queensland
10:00 – 10:45
How we Claude Code · (Workshop) · Jason Schwartz, Anthropic
11:00 – 11:45
Ship your first Managed Agent · (Workshop) · Koki Yoshida, Anthropic
11:30 – 12:00
How to integrate Claude into your daily life · (Builder stage // presented in Japanese) · Yuta Hayashi, Determinant, Inc.
11:45 – 13:30
Lunch
12:00 – 12:45
Agents that remember · (Workshop) · Sam Jiang, Anthropic
13:00 – 13:45
13:15 – 13:45
The last mile is the spec · (Founder stage // presented in Japanese) · Hitoshi Tsuyuki, Tsukumo Labs Inc.; Sumiki Hori, Tsukumo Labs Inc.
Same model, three different worlds: Japan, India, Australia · (Builder stage) · Jason Bigman, Anthropic; Rye Smith, Spruik Co.; Sumeet Doshi, HaemoLink; Yuta Hayashi, Determinant, Inc.
14:00 – 14:30
Code less, query more with sub-agents and data · (Founder stage // presented in Japanese) · Kenta Yamamoto, primeNumber Inc.
14:00 – 14:45
14:45 – 15:15
15:00 – 15:45
Agent Battle: Mine the most diamonds in 45 minutes · (Workshop) · Liam Plambeck, Anthropic
15:30 – 16:00
Rewriting Bun in Rust · (Founder stage) · Jarred Sumner, Anthropic
15:45 – 18:00
Closing reception

Keynotes, demos, and conversations with the teams behind Claude. Recorded at Code w/ Claude 2026 Tokyo and ready to replay.