Using airline refund fee calculation as a case study, we at Myrealtrip and AICX will share how we solved the latency, consistency, and testability problems that surfaced when an LLM was asked to handle the math. We will then apply the same lens to teams and discuss what an AI-native operating model looks like when the bottleneck is no longer writing code but deciding what to ship.

Demos and office hours run all day. Drop by for a demo between sessions. Sign up in advance for office hours. All times in Japan Standard Time (JST).

A note on language. Sessions run primarily in English with some in Japanese (marked on the agenda), and live simultaneous interpretation is available in both directions throughout the event. Office hours are held in English.

08:30 – 09:30
  Check-in and breakfast

09:30 – 09:45
  Community general session (Founder stage)
    Boris Cherny · Anthropic

10:00 – 10:30
  Building AI-native across industries with NTT, Mizuho and Mercari (Founder stage)
    Carlos Donderis · Mercari
    Takashi Ebihara · NTT Inc
    Tatsuto Fujii · Mizuho Financial Group, Inc.
  What happens when domain experts can finally build (Builder stage)
    Jason Tangen · University of Queensland

10:00 – 10:45
  How we Claude Code (Workshop)
    Jason Schwartz · Anthropic

11:00 – 11:45
  Ship your first Managed Agent (Workshop)
    Koki Yoshida · Anthropic

11:30 – 12:00
  How to integrate Claude into your daily life (Builder stage // presented in Japanese)
    Yuta Hayashi · Determinant, Inc.

12:00 – 12:45
  Agents that remember (Workshop)
    Sam Jiang · Anthropic

11:45 – 13:30
  Lunch

13:00 – 13:45

13:15 – 13:45
  The last mile is the spec (Founder stage // presented in Japanese)
    Hitoshi Tsuyuki · Tsukumo Labs Inc.
    Sumiki Hori · Tsukumo Labs Inc.
  Same model, three different worlds: Japan, India, Australia (Builder stage)
    Jason Bigman · Anthropic
    Rye Smith · Spruik Co.
    Sumeet Doshi · HaemoLink
    Yuta Hayashi · Determinant, Inc.

14:00 – 14:30
  Code less, query more with sub-agents and data (Founder stage // presented in Japanese)
    Kenta Yamamoto · primeNumber Inc.

14:00 – 14:45

14:45 – 15:15

15:00 – 15:45
  Agent Battle: Mine the most diamonds in 45 minutes (Workshop)
    Liam Plambeck · Anthropic

15:30 – 16:00
  Rewriting Bun in Rust (Founder stage)
    Jarred Sumner · Anthropic

15:45 – 18:00
  Closing reception

Keynotes, demos, and conversations with the teams behind Claude. Recorded at Code w/ Claude 2026 Tokyo and ready to replay.