Demos and office hours run all day. Drop by for a demo between sessions, and sign up in advance for office hours. All times are in Japan Standard Time (JST).

A note on language: sessions run primarily in English, with some in Japanese (marked on the agenda). Live simultaneous interpretation is available in both directions throughout the event. Office hours are held in English.

08:30 – 09:30
Check-in and breakfast
09:30 – 09:45
Community general session · (Founder stage)
Boris Cherny, Anthropic
10:00 – 10:30
Building AI-native across industries with NTT, Mizuho and Mercari · (Founder stage)
Carlos Donderis, Mercari
Takashi Ebihara, NTT Inc
Tatsuto Fujii, Mizuho Financial Group, Inc.
What happens when domain experts can finally build · (Builder stage)
Jason Tangen, University of Queensland
10:00 – 10:45
How we Claude Code · (Workshop)
Jason Schwartz, Anthropic
11:00 – 11:45
Ship your first Managed Agent · (Workshop)
Koki Yoshida, Anthropic
11:30 – 12:00
How to integrate Claude into your daily life · (Builder stage // presented in Japanese)
Yuta Hayashi, Determinant, Inc.
11:45 – 13:30
Lunch
12:00 – 12:45
Agents that remember · (Workshop)
Sam Jiang, Anthropic
13:00 – 13:45
13:15 – 13:45
The last mile is the spec · (Founder stage // presented in Japanese)
Hitoshi Tsuyuki, Tsukumo Labs Inc.
Sumiki Hori, Tsukumo Labs Inc.
Same model, three different worlds: Japan, India, Australia · (Builder stage)
Jason Bigman, Anthropic
Rye Smith, Spruik Co.
Sumeet Doshi, HaemoLink
Yuta Hayashi, Determinant, Inc.
14:00 – 14:30
Code less, query more with sub-agents and data · (Founder stage // presented in Japanese)
Kenta Yamamoto, primeNumber Inc.
14:00 – 14:45
14:45 – 15:15
15:00 – 15:45
Agent Battle: Mine the most diamonds in 45 minutes · (Workshop)
Liam Plambeck, Anthropic
15:30 – 16:00
Rewriting Bun in Rust · (Founder stage)
Jarred Sumner, Anthropic
15:45 – 18:00
Closing reception

Keynotes, demos, and conversations with the teams behind Claude. Recorded at Code w/ Claude 2026 Tokyo and ready to replay.

Community general session | Session | Code w/ Claude 2026