Jarred Sumner, creator of Bun, walks through why and how his team rewrote Bun in Rust using dynamic workflows in Claude Code.
Demos and office hours run all day. Drop by for a demo between sessions. Sign up in advance for office hours. All times in Japan Standard Time (JST).
A note on language. Sessions run primarily in English with some in Japanese (marked on the agenda), and live simultaneous interpretation is available in both directions throughout the event. Office hours are held in English.
08:30 – 09:30
Check-in and breakfast
09:30 – 09:45
Morning sessions
10:00 – 10:30
Building AI-native across industries with NTT, Mizuho and Mercari · (Founder stage) · Carlos Donderis, Mercari; Takashi Ebihara, NTT Inc; Tatsuto Fujii, Mizuho Financial Group, Inc.
What happens when domain experts can finally build · (Builder stage) · Jason Tangen, University of Queensland
10:00 – 10:45
10:45 – 11:15
From Claude prototype to production: How Myrealtrip builds and ships AI workflows · (Founder stage) · Wonjin Hur, Myrealtrip
Code for loved ones: Building customized software to bypass language barriers with my girlfriend · (Builder stage) · Siyuan Yan (Matt), Kyushu University
11:00 – 11:45
11:30 – 12:00
The 1% problem: How domain expertise + Claude let a 2-person team hit #1 on a global classification benchmark · (Founder stage) · Gahee Seo, Federation
How to integrate Claude into your daily life · (Builder stage, presented in Japanese) · Yuta Hayashi, Determinant, Inc.
12:00 – 12:45
11:45 – 13:30
Lunch
Afternoon sessions
13:00 – 13:45
13:15 – 13:45
The last mile is the spec · (Founder stage, presented in Japanese) · Hitoshi Tsuyuki, Tsukumo Labs Inc.; Sumiki Hori, Tsukumo Labs Inc.
Same model, three different worlds: Japan, India, Australia · (Builder stage) · Jason Bigman, Anthropic; Rye Smith, Spruik Co.; Sumeet Doshi, HaemoLink; Yuta Hayashi, Determinant, Inc.
14:00 – 14:30
Code less, query more with sub-agents and data · (Founder stage, presented in Japanese) · Kenta Yamamoto, primeNumber Inc.
How I built a legal platform for 280 million people at the Claude Code Hackathon · (Builder stage) · Ilham Firdausi Putra, Pasal.id
14:00 – 14:45
Tool, skill, or subagent? Decomposing an agent that outgrew its prompt · (Workshop) · Karan Sampath, Anthropic
14:45 – 15:15
Manager 11: How I finally shipped my dream football management game with Claude · (Founder stage) · Rye Smith, Spruik Co.
15:00 – 15:45
15:30 – 16:00
Evening
15:45 – 18:00
Closing reception
Keynotes, demos, and conversations with the teams behind Claude. Recorded at Code w/ Claude 2026 Tokyo and ready to replay.