Claude is identical in Tokyo, Mumbai, and Melbourne, but what gets built with it looks completely different. Three builders who anchor their local Claude communities compare ground truth from their scenes: who's actually building, what's taking off in each region, what's still missing, and what should get built next. A bilingual conversation in Japanese and English, moderated by Anthropic's Head of Community.

Demos and office hours run all day. Drop by for a demo between sessions. Sign up in advance for office hours. All times in Japan Standard Time (JST).

A note on language: sessions run primarily in English, with some in Japanese (marked on the agenda), and live simultaneous interpretation is available in both directions throughout the event. Office hours are held in English.

08:30 – 09:30
Check-in and breakfast
09:30 – 09:45
Community general session · (Founder stage) · Boris Cherny, Anthropic
10:00 – 10:30
Building AI-native across industries with NTT, Mizuho and Mercari · (Founder stage) · Carlos Donderis, Mercari; Takashi Ebihara, NTT Inc; Tatsuto Fujii, Mizuho Financial Group, Inc.
What happens when domain experts can finally build · (Builder stage) · Jason Tangen, University of Queensland
10:00 – 10:45
How we Claude Code · (Workshop) · Jason Schwartz, Anthropic
11:00 – 11:45
Ship your first Managed Agent · (Workshop) · Koki Yoshida, Anthropic
11:30 – 12:00
How to integrate Claude into your daily life · (Builder stage // presented in Japanese) · Yuta Hayashi, Determinant, Inc.
12:00 – 12:45
Agents that remember · (Workshop) · Sam Jiang, Anthropic
11:45 – 13:30
Lunch
13:00 – 13:45
13:15 – 13:45
The last mile is the spec · (Founder stage // presented in Japanese) · Hitoshi Tsuyuki, Tsukumo Labs Inc.; Sumiki Hori, Tsukumo Labs Inc.
Same model, three different worlds: Japan, India, Australia · (Builder stage) · Jason Bigman, Anthropic; Rye Smith, Spruik Co.; Sumeet Doshi, HaemoLink; Yuta Hayashi, Determinant, Inc.
14:00 – 14:30
Code less, query more with sub-agents and data · (Founder stage // presented in Japanese) · Kenta Yamamoto, primeNumber Inc.
14:00 – 14:45
14:45 – 15:15
15:00 – 15:45
Agent Battle: Mine the most diamonds in 45 minutes · (Workshop) · Liam Plambeck, Anthropic
15:30 – 16:00
Rewriting Bun in Rust · (Founder stage) · Jarred Sumner, Anthropic
15:45 – 18:00
Closing reception

Keynotes, demos, and conversations with the teams behind Claude. Recorded at Code w/ Claude 2026 Tokyo and ready to replay.