Build and ship a working incident-investigator agent on Anthropic's Managed Agents platform: define an Agent, Environment, and Session, stream events, and wire up custom tools, all in six functions. You'll leave with a running agent, the mental model for the server-side loop, and a roadmap to production features like subagents, vaults, and memory.

Demos and office hours run all day. Drop by for a demo between sessions, and sign up in advance for office hours. All times are in Japan Standard Time (JST).

A note on language: sessions run primarily in English, with some in Japanese (marked on the agenda), and live simultaneous interpretation is available in both directions throughout the event. Office hours are held in English.

08:30 – 09:30
Check-in and breakfast

09:30 – 09:45
Community general session · Founder stage · Boris Cherny (Anthropic)

10:00 – 10:30
Building AI-native across industries with NTT, Mizuho and Mercari · Founder stage · Carlos Donderis (Mercari), Takashi Ebihara (NTT Inc), Tatsuto Fujii (Mizuho Financial Group, Inc.)
What happens when domain experts can finally build · Builder stage · Jason Tangen (University of Queensland)

10:00 – 10:45
How we Claude Code · Workshop · Jason Schwartz (Anthropic)

11:00 – 11:45
Ship your first Managed Agent · Workshop · Koki Yoshida (Anthropic)

11:30 – 12:00
How to integrate Claude into your daily life · Builder stage, presented in Japanese · Yuta Hayashi (Determinant, Inc.)

12:00 – 12:45
Agents that remember · Workshop · Sam Jiang (Anthropic)

11:45 – 13:30
Lunch

13:00 – 13:45

13:15 – 13:45
The last mile is the spec · Founder stage, presented in Japanese · Hitoshi Tsuyuki (Tsukumo Labs Inc.), Sumiki Hori (Tsukumo Labs Inc.)
Same model, three different worlds: Japan, India, Australia · Builder stage · Jason Bigman (Anthropic), Rye Smith (Spruik Co.), Sumeet Doshi (HaemoLink), Yuta Hayashi (Determinant, Inc.)

14:00 – 14:30
Code less, query more with sub-agents and data · Founder stage, presented in Japanese · Kenta Yamamoto (primeNumber Inc.)

14:00 – 14:45

14:45 – 15:15

15:00 – 15:45
Agent Battle: Mine the most diamonds in 45 minutes · Workshop · Liam Plambeck (Anthropic)

15:30 – 16:00
Rewriting Bun in Rust · Founder stage · Jarred Sumner (Anthropic)

15:45 – 18:00
Closing reception

Keynotes, demos, and conversations with the teams behind Claude. Recorded at Code w/ Claude 2026 Tokyo and ready to replay.

Ship your first Managed Agent | Session | Code w/ Claude 2026