After six months of enterprise AI work in Japan, Tsukumo Labs keeps hitting the same wall. The team turns opt-in desktop traces into reviewed specs that run as Claude-powered agents, and the hard part is segmenting noisy, cross-app activity into stable patterns. For most Claude-powered products, the bottleneck isn't the model or the harness; it's the missing observation layer upstream of every prompt.
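
To make the segmentation problem concrete, here is a minimal sketch of one simple heuristic, not Tsukumo Labs' method: split a trace at idle gaps, drop apps treated as noise, collapse repeated app switches, and keep only the sequences that recur. The Event fields, function names, app names, 300-second gap, and minimum count of 2 are all hypothetical choices made for illustration.

```python
from collections import Counter
from dataclasses import dataclass
from itertools import groupby


@dataclass(frozen=True)
class Event:
    """Hypothetical trace record: a timestamp and the app in focus."""
    t: float  # seconds since the start of the trace
    app: str


def segment(events, idle_gap=300):
    """Split events wherever the pause exceeds idle_gap seconds (assumed threshold)."""
    segments = []
    for event in sorted(events, key=lambda e: e.t):
        if segments and event.t - segments[-1][-1].t <= idle_gap:
            segments[-1].append(event)
        else:
            segments.append([event])
    return segments


def signature(seg, noise):
    """Reduce a segment to its app sequence, skipping noise and consecutive repeats."""
    apps = (e.app for e in seg if e.app not in noise)
    return tuple(app for app, _ in groupby(apps))


def stable_patterns(events, noise=frozenset(), idle_gap=300, min_count=2):
    """Return non-empty app sequences seen at least min_count times (assumed cutoff)."""
    counts = Counter(signature(s, noise) for s in segment(events, idle_gap))
    return {sig: n for sig, n in counts.items() if sig and n >= min_count}


# Hypothetical trace: the same task twice (once interrupted by chat), then a one-off.
trace = [
    Event(0, "mail"), Event(40, "sheet"), Event(60, "chat"),
    Event(90, "sheet"), Event(150, "erp"),
    Event(1000, "mail"), Event(1030, "sheet"), Event(1100, "erp"),
    Event(2000, "browser"),
]
patterns = stable_patterns(trace, noise={"chat"})
print(patterns)  # {('mail', 'sheet', 'erp'): 2}
```

Without the noise filter, the single chat interruption makes the two runs look like different tasks and no pattern survives. That fragility is a small version of the problem described above.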

Demos and office hours run all day. Drop by for a demo between sessions, and sign up in advance for office hours. All times are in Japan Standard Time (JST).

A note on language: sessions run primarily in English, with some in Japanese (marked on the agenda). Live simultaneous interpretation is available in both directions throughout the event. Office hours are held in English.

08:30 – 09:30
Check-in and breakfast

09:30 – 09:45
Community general session · (Founder stage) · Boris Cherny, Anthropic

10:00 – 10:30
Building AI-native across industries with NTT, Mizuho and Mercari · (Founder stage) · Carlos Donderis, Mercari; Takashi Ebihara, NTT Inc; Tatsuto Fujii, Mizuho Financial Group, Inc.
What happens when domain experts can finally build · (Builder stage) · Jason Tangen, University of Queensland

10:00 – 10:45
How we Claude Code · (Workshop) · Jason Schwartz, Anthropic

11:00 – 11:45
Ship your first Managed Agent · (Workshop) · Koki Yoshida, Anthropic

11:30 – 12:00
How to integrate Claude into your daily life · (Builder stage // presented in Japanese) · Yuta Hayashi, Determinant, Inc.

11:45 – 13:30
Lunch

12:00 – 12:45
Agents that remember · (Workshop) · Sam Jiang, Anthropic

13:00 – 13:45

13:15 – 13:45
The last mile is the spec · (Founder stage // presented in Japanese) · Hitoshi Tsuyuki, Tsukumo Labs Inc.; Sumiki Hori, Tsukumo Labs Inc.
Same model, three different worlds: Japan, India, Australia · (Builder stage) · Jason Bigman, Anthropic; Rye Smith, Spruik Co.; Sumeet Doshi, HaemoLink; Yuta Hayashi, Determinant, Inc.

14:00 – 14:30
Code less, query more with sub-agents and data · (Founder stage // presented in Japanese) · Kenta Yamamoto, primeNumber Inc.

14:00 – 14:45

14:45 – 15:15

15:00 – 15:45
Agent Battle: Mine the most diamonds in 45 minutes · (Workshop) · Liam Plambeck, Anthropic

15:30 – 16:00
Rewriting Bun in Rust · (Founder stage) · Jarred Sumner, Anthropic

15:45 – 18:00
Closing reception

Keynotes, demos, and conversations with the teams behind Claude. Recorded at Code w/ Claude 2026 Tokyo and ready to replay.