When does logic belong in a tool, a skill, or a subagent? You'll learn the decision framework by doing: inherit a 402-line inventory agent, decompose it live on Claude Managed Agents, and run evals after every change to see which results flip.
Demos and office hours run all day. Drop by for a demo between sessions. Sign up in advance for office hours. All times in Japan Standard Time (JST).
A note on language: sessions run primarily in English, with some in Japanese (marked on the agenda). Live simultaneous interpretation is available in both directions throughout the event. Office hours are held in English.
08:30 – 09:30
Check-in and breakfast
09:30 – 09:45
Morning sessions
10:00 – 10:30
Building AI-native across industries with NTT, Mizuho and Mercari · (Founder stage) · Carlos Donderis, Mercari; Takashi Ebihara, NTT Inc; Tatsuto Fujii, Mizuho Financial Group, Inc.
What happens when domain experts can finally build · (Builder stage) · Jason Tangen, University of Queensland
10:00 – 10:45
10:45 – 11:15
From Claude prototype to production: How Myrealtrip builds and ships AI workflows · (Founder stage) · Wonjin Hur, Myrealtrip
Code for loved ones: Building customized software to bypass language barriers with my girlfriend · (Builder stage) · Siyuan Yan (Matt), Kyushu University
11:00 – 11:45
11:30 – 12:00
The 1% problem: How domain expertise + Claude let a 2-person team hit #1 on a global classification benchmark · (Founder stage) · Gahee Seo, Federation
How to integrate Claude into your daily life · (Builder stage, presented in Japanese) · Yuta Hayashi, Determinant, Inc.
12:00 – 12:45
11:45 – 13:30
Lunch
Afternoon sessions
13:00 – 13:45
13:15 – 13:45
The last mile is the spec · (Founder stage, presented in Japanese) · Hitoshi Tsuyuki, Tsukumo Labs Inc.; Sumiki Hori, Tsukumo Labs Inc.
Same model, three different worlds: Japan, India, Australia · (Builder stage) · Jason Bigman, Anthropic; Rye Smith, Spruik Co.; Sumeet Doshi, HaemoLink; Yuta Hayashi, Determinant, Inc.
14:00 – 14:30
Code less, query more with sub-agents and data · (Founder stage, presented in Japanese) · Kenta Yamamoto, primeNumber Inc.
How I built a legal platform for 280 million people at the Claude Code Hackathon · (Builder stage) · Ilham Firdausi Putra, Pasal.id
14:00 – 14:45
Tool, skill, or subagent? Decomposing an agent that outgrew its prompt · (Workshop) · Karan Sampath, Anthropic
14:45 – 15:15
Manager 11: How I finally shipped my dream football management game with Claude · (Founder stage) · Rye Smith, Spruik Co.
15:00 – 15:45
15:30 – 16:00
Evening
15:45 – 18:00
Closing reception
Keynotes, demos, and conversations with the teams behind Claude. Recorded at Code w/ Claude 2026 Tokyo and ready to replay.