freee is rebuilding its product from the ground up to become the SaaS that AI finds easiest to use, so that back-office work finishes itself and only the outcome reaches the customer. Co-Founder & CAIO Ryu Yokoji walks through the design philosophy behind freee-mcp (released as official OSS), the guardrails that let AI fully run core operations like accounting and payroll, and the shift that is turning customers into builders.

Demos and office hours run all day. Drop by for a demo between sessions. Sign up in advance for office hours. All times in Japan Standard Time (JST).

A note on language. Sessions run primarily in English with some in Japanese (marked on the agenda), and live simultaneous interpretation is available in both directions throughout the event. Office hours are held in English.

08:00 – 09:00
Check-in and breakfast
09:00 – 10:00
Opening keynote · (Main stage) · Angela Jiang (Anthropic), Cat Wu (Anthropic), Dianne Penn (Anthropic), Katelyn Lesse (Anthropic)
10:00 – 10:30
Morning break
10:30 – 11:00
What's new in Claude Code · (Main stage) · Charmaine Lee (Anthropic)
Memory and dreaming for self-learning agents · (Breakout stage) · Mahesh Murag (Anthropic)
10:30 – 11:15
Picking the right model · (Workshop) · Rodrigo Olivares (Anthropic)
11:15 – 11:45
The expanding toolkit · (Breakout stage) · Jake Dejno (Anthropic)
11:30 – 12:15
Beyond the basics with Claude Code · (Workshop) · Sosuke Suzuki (Anthropic)
12:00 – 12:30
How to get to production faster with Claude Managed Agents · (Main stage) · Jess Yan (Anthropic), Michael Cohen (Anthropic), Yusuke Kaji (Rakuten Group, Inc.)
From "AI-assisted" to "AI-delegated": Redesigning the development process to standardize AI across the org · (Breakout stage // presented in Japanese) · Kohei Noguchi (CyberAgent, Inc. / MG-DX Inc.)
12:30 – 14:00
Lunch
12:30 – 13:15
Stop babysitting your agents · (Workshop) · Sid Bidasaria (Anthropic)
13:30 – 14:15
AI with Claude on AWS: From code to orchestration · (Workshop // presented in Japanese) · Kazuya Iwami (AWS)
13:50 – 14:20
Rakuten's AI-nization: Autonomy × empowerment · (Main stage // presented in Japanese) · Yusuke Kaji (Rakuten Group, Inc.)
The thinking lever · (Breakout stage) · Donny Greenberg (Anthropic)
14:30 – 15:15
14:35 – 15:05
Building an AI-native engineering organization at Mizuho · (Main stage // presented in Japanese) · Kentaro Someya (Mizuho Financial Group, Inc.), Tatsuto Fujii (Mizuho Financial Group, Inc.)
Running an AI-native engineering org · (Breakout stage) · Fiona Fung (Anthropic)
15:20 – 15:50
The capability curve · (Main stage) · Theo Chu (Anthropic)
Rebuilding SaaS for AI: Where the done-for-you experience finally began · (Breakout stage // presented in Japanese) · Ryu Yokoji (freee K.K.)
15:30 – 16:15
Build AI agents using Claude in Microsoft Foundry · (Workshop // presented in Japanese) · Madoka Chiyoda (Microsoft), Nobu Tanahashi (Microsoft)
16:05 – 16:35
How NRI picks models with business-task benchmarks: A continuous eval loop for enterprise adoption · (Main stage // presented in Japanese) · Yuki Kitamura (Nomura Research Institute, Ltd.)
Building with Claude on Google Cloud · (Breakout stage // presented in Japanese) · Ivan Nardini (Google Cloud), Kaz Sato (Google Cloud)
16:30 – 17:15
Build a proactive agent workflow with Claude Code · (Workshop) · Ash Prabaker (Anthropic), Christian Ryan (Anthropic)
16:50 – 17:20
Getting more out of the Claude Platform · (Main stage) · Brad Abrams (Anthropic), Rod Howarth (Anthropic)
Toward human-on-the-loop: How Mercari is transforming our software development into AI-native · (Breakout stage // presented in Japanese) · Yu Nakai (Mercari, Inc.)
17:30 – 18:15
The prompting playbook · (Workshop) · Hannah Moran (Anthropic)
17:35 – 18:05
The democratization of software development, and the future of the Japanese community · (Main stage // presented in Japanese) · Junichiro Tsuji (Anthropic)
18:00 – 20:00
Evening reception

Keynotes, demos, and conversations with the teams behind Claude. Recorded at Code w/ Claude 2026 Tokyo and ready to replay.