Building agents used to mean spending development cycles on secure infrastructure, state management, and permissioning, then reworking your agent loops for every model upgrade. Managed Agents, on the Claude Platform, now handles that layer for you. This session covers the fundamentals of building and deploying a production-grade agent, and you'll hear firsthand how Rakuten is using Managed Agents to power its work.

Demos and office hours run all day. Drop by for a demo between sessions, and sign up in advance for office hours. All times are in Japan Standard Time (JST).

A note on language: sessions run primarily in English, with some in Japanese (marked on the agenda), and live simultaneous interpretation is available in both directions throughout the event. Office hours are held in English.

08:00 – 09:00
Check-in and breakfast
09:00 – 10:00
Opening keynote · (Main stage) · Angela Jiang (Anthropic), Cat Wu (Anthropic), Dianne Penn (Anthropic), Katelyn Lesse (Anthropic)
10:00 – 10:30
Morning break
10:30 – 11:00
What's new in Claude Code · (Main stage) · Charmaine Lee (Anthropic)
Memory and dreaming for self-learning agents · (Breakout stage) · Mahesh Murag (Anthropic)
10:30 – 11:15
Picking the right model · (Workshop) · Rodrigo Olivares (Anthropic)
11:15 – 11:45
The expanding toolkit · (Breakout stage) · Jake Dejno (Anthropic)
11:30 – 12:15
Beyond the basics with Claude Code · (Workshop) · Sosuke Suzuki (Anthropic)
12:00 – 12:30
How to get to production faster with Claude Managed Agents · (Main stage) · Jess Yan (Anthropic), Michael Cohen (Anthropic), Yusuke Kaji (Rakuten Group, Inc.)
From "AI-assisted" to "AI-delegated": Redesigning the development process to standardize AI across the org · (Breakout stage // presented in Japanese) · Kohei Noguchi (CyberAgent, Inc. / MG-DX Inc.)
12:30 – 14:00
Lunch
12:30 – 13:15
Stop babysitting your agents · (Workshop) · Sid Bidasaria (Anthropic)
13:30 – 14:15
AI with Claude on AWS: From code to orchestration · (Workshop // presented in Japanese) · Kazuya Iwami (AWS)
13:50 – 14:20
Rakuten's AI-nization: Autonomy × empowerment · (Main stage // presented in Japanese) · Yusuke Kaji (Rakuten Group, Inc.)
The thinking lever · (Breakout stage) · Donny Greenberg (Anthropic)
14:30 – 15:15
14:35 – 15:05
Building an AI-native engineering organization at Mizuho · (Main stage // presented in Japanese) · Kentaro Someya (Mizuho Financial Group, Inc.), Tatsuto Fujii (Mizuho Financial Group, Inc.)
Running an AI-native engineering org · (Breakout stage) · Fiona Fung (Anthropic)
15:20 – 15:50
The capability curve · (Main stage) · Theo Chu (Anthropic)
Rebuilding SaaS for AI: Where the done-for-you experience finally began · (Breakout stage // presented in Japanese) · Ryu Yokoji (freee K.K.)
15:30 – 16:15
Build AI agents using Claude in Microsoft Foundry · (Workshop // presented in Japanese) · Madoka Chiyoda (Microsoft), Nobu Tanahashi (Microsoft)
16:05 – 16:35
How NRI picks models with business-task benchmarks: A continuous eval loop for enterprise adoption · (Main stage // presented in Japanese) · Yuki Kitamura (Nomura Research Institute, Ltd.)
Building with Claude on Google Cloud · (Breakout stage // presented in Japanese) · Ivan Nardini (Google Cloud), Kaz Sato (Google Cloud)
16:30 – 17:15
Build a proactive agent workflow with Claude Code · (Workshop) · Ash Prabaker (Anthropic), Christian Ryan (Anthropic)
16:50 – 17:20
Getting more out of the Claude Platform · (Main stage) · Brad Abrams (Anthropic), Rod Howarth (Anthropic)
Toward human-on-the-loop: How Mercari is transforming our software development into AI-native · (Breakout stage // presented in Japanese) · Yu Nakai (Mercari, Inc.)
17:30 – 18:15
The prompting playbook · (Workshop) · Hannah Moran (Anthropic)
17:35 – 18:05
The democratization of software development, and the future of the Japanese community · (Main stage // presented in Japanese) · Junichiro Tsuji (Anthropic)
18:00 – 20:00
Evening reception

Keynotes, demos, and conversations with the teams behind Claude. Recorded at Code w/ Claude 2026 Tokyo and ready to replay.

How to get to production faster with Claude Managed Agents | Session | Code w/ Claude 2026