Cut cost, manage context, boost intelligence. In this session, we'll show you how to put our latest platform capabilities to work. Through live demos, you'll see what great prompt caching looks like; learn to keep context lean for long-running agents with tool search, programmatic tool calling, and compaction; and use the advisor strategy for a cost-effective intelligence boost.

Demos and office hours run all day. Drop by for a demo between sessions, and sign up in advance for office hours. All times are in Japan Standard Time (JST).

A note on language. Sessions run primarily in English with some in Japanese (marked on the agenda), and live simultaneous interpretation is available in both directions throughout the event. Office hours are held in English.

08:00 – 09:00
Check-in and breakfast
09:00 – 10:00
Opening keynote · (Main stage) · Angela Jiang (Anthropic), Cat Wu (Anthropic), Dianne Penn (Anthropic), Katelyn Lesse (Anthropic)
10:00 – 10:30
Morning break
10:30 – 11:00
What's new in Claude Code · (Main stage) · Charmaine Lee (Anthropic)
Memory and dreaming for self-learning agents · (Breakout stage) · Mahesh Murag (Anthropic)
10:30 – 11:15
Picking the right model · (Workshop) · Rodrigo Olivares (Anthropic)
11:15 – 11:45
The expanding toolkit · (Breakout stage) · Jake Dejno (Anthropic)
11:30 – 12:15
Beyond the basics with Claude Code · (Workshop) · Sosuke Suzuki (Anthropic)
12:00 – 12:30
How to get to production faster with Claude Managed Agents · (Main stage) · Jess Yan (Anthropic), Michael Cohen (Anthropic), Yusuke Kaji (Rakuten Group, Inc.)
From "AI-assisted" to "AI-delegated": Redesigning the development process to standardize AI across the org · (Breakout stage // presented in Japanese) · Kohei Noguchi (CyberAgent, Inc. / MG-DX Inc.)
12:30 – 14:00
Lunch
12:30 – 13:15
Stop babysitting your agents · (Workshop) · Sid Bidasaria (Anthropic)
13:30 – 14:15
AI with Claude on AWS: From code to orchestration · (Workshop // presented in Japanese) · Kazuya Iwami (AWS)
13:50 – 14:20
Rakuten's AI-nization: Autonomy × empowerment · (Main stage // presented in Japanese) · Yusuke Kaji (Rakuten Group, Inc.)
The thinking lever · (Breakout stage) · Donny Greenberg (Anthropic)
14:30 – 15:15
14:35 – 15:05
Building an AI-native engineering organization at Mizuho · (Main stage // presented in Japanese) · Kentaro Someya (Mizuho Financial Group, Inc.), Tatsuto Fujii (Mizuho Financial Group, Inc.)
Running an AI-native engineering org · (Breakout stage) · Fiona Fung (Anthropic)
15:20 – 15:50
The capability curve · (Main stage) · Theo Chu (Anthropic)
Rebuilding SaaS for AI: Where the done-for-you experience finally began · (Breakout stage // presented in Japanese) · Ryu Yokoji (freee K.K.)
15:30 – 16:15
Build AI agents using Claude in Microsoft Foundry · (Workshop // presented in Japanese) · Madoka Chiyoda (Microsoft), Nobu Tanahashi (Microsoft)
16:05 – 16:35
How NRI picks models with business-task benchmarks: A continuous eval loop for enterprise adoption · (Main stage // presented in Japanese) · Yuki Kitamura (Nomura Research Institute, Ltd.)
Building with Claude on Google Cloud · (Breakout stage // presented in Japanese) · Ivan Nardini (Google Cloud), Kaz Sato (Google Cloud)
16:30 – 17:15
Build a proactive agent workflow with Claude Code · (Workshop) · Ash Prabaker (Anthropic), Christian Ryan (Anthropic)
16:50 – 17:20
Getting more out of the Claude Platform · (Main stage) · Brad Abrams (Anthropic), Rod Howarth (Anthropic)
Toward human-on-the-loop: How Mercari is transforming our software development into AI-native · (Breakout stage // presented in Japanese) · Yu Nakai (Mercari, Inc.)
17:30 – 18:15
The prompting playbook · (Workshop) · Hannah Moran (Anthropic)
17:35 – 18:05
The democratization of software development, and the future of the Japanese community · (Main stage // presented in Japanese) · Junichiro Tsuji (Anthropic)
18:00 – 20:00
Evening reception

Keynotes, demos, and conversations with the teams behind Claude. Recorded at Code w/ Claude 2026 Tokyo and ready to replay.