Canva AI is a fully agentic, conversational platform that uses Claude and serves tens of millions of users a month. Danny Wu, Head of AI Products, walks through the architecture behind it: the cost and reliability tradeoffs of operating at this scale, and what the team would do differently if it were building the platform from scratch today.

Demos and office hours run all day. Drop by for a demo between sessions, and sign up in advance for office hours. All times are in Japan Standard Time (JST).

A note on language: sessions run primarily in English, with some in Japanese (marked on the agenda). Live simultaneous interpretation is available in both directions throughout the event. Office hours are held in English.

08:00 – 09:00
Check-in and breakfast
09:00 – 10:00
Opening keynote · (Main stage) · Angela Jiang (Anthropic), Cat Wu (Anthropic), Dianne Penn (Anthropic), Katelyn Lesse (Anthropic)
10:00 – 10:30
Morning break
10:30 – 11:00
What's new in Claude Code · (Main stage) · Charmaine Lee (Anthropic)
Memory and dreaming for self-learning agents · (Breakout stage) · Mahesh Murag (Anthropic)
10:30 – 11:15
Picking the right model · (Workshop) · Rodrigo Olivares (Anthropic)
11:15 – 11:45
The expanding toolkit · (Breakout stage) · Jake Dejno (Anthropic)
11:30 – 12:15
Beyond the basics with Claude Code · (Workshop) · Sosuke Suzuki (Anthropic)
12:00 – 12:30
How to get to production faster with Claude Managed Agents · (Main stage) · Jess Yan (Anthropic), Michael Cohen (Anthropic), Yusuke Kaji (Rakuten Group, Inc.)
From "AI-assisted" to "AI-delegated": Redesigning the development process to standardize AI across the org · (Breakout stage // presented in Japanese) · Kohei Noguchi (CyberAgent, Inc. / MG-DX Inc.)
12:30 – 14:00
Lunch
12:30 – 13:15
Stop babysitting your agents · (Workshop) · Sid Bidasaria (Anthropic)
13:30 – 14:15
AI with Claude on AWS: From code to orchestration · (Workshop // presented in Japanese) · Kazuya Iwami (AWS)
13:50 – 14:20
Rakuten's AI-nization: Autonomy × empowerment · (Main stage // presented in Japanese) · Yusuke Kaji (Rakuten Group, Inc.)
The thinking lever · (Breakout stage) · Donny Greenberg (Anthropic)
14:30 – 15:15
14:35 – 15:05
Building an AI-native engineering organization at Mizuho · (Main stage // presented in Japanese) · Kentaro Someya (Mizuho Financial Group, Inc.), Tatsuto Fujii (Mizuho Financial Group, Inc.)
Running an AI-native engineering org · (Breakout stage) · Fiona Fung (Anthropic)
15:20 – 15:50
The capability curve · (Main stage) · Theo Chu (Anthropic)
Rebuilding SaaS for AI: Where the done-for-you experience finally began · (Breakout stage // presented in Japanese) · Ryu Yokoji (freee K.K.)
15:30 – 16:15
Build AI agents using Claude in Microsoft Foundry · (Workshop // presented in Japanese) · Madoka Chiyoda (Microsoft), Nobu Tanahashi (Microsoft)
16:05 – 16:35
How NRI picks models with business-task benchmarks: A continuous eval loop for enterprise adoption · (Main stage // presented in Japanese) · Yuki Kitamura (Nomura Research Institute, Ltd.)
Building with Claude on Google Cloud · (Breakout stage // presented in Japanese) · Ivan Nardini (Google Cloud), Kaz Sato (Google Cloud)
16:30 – 17:15
Build a proactive agent workflow with Claude Code · (Workshop) · Ash Prabaker (Anthropic), Christian Ryan (Anthropic)
16:50 – 17:20
Getting more out of the Claude Platform · (Main stage) · Brad Abrams (Anthropic), Rod Howarth (Anthropic)
Toward human-on-the-loop: How Mercari is transforming our software development into AI-native · (Breakout stage // presented in Japanese) · Yu Nakai (Mercari, Inc.)
17:30 – 18:15
The prompting playbook · (Workshop) · Hannah Moran (Anthropic)
17:35 – 18:05
The democratization of software development, and the future of the Japanese community · (Main stage // presented in Japanese) · Junichiro Tsuji (Anthropic)
18:00 – 20:00
Evening reception

Keynotes, demos, and conversations with the teams behind Claude. Recorded at Code w/ Claude 2026 Tokyo and ready to replay.

Inside Canva AI: Architecting an agentic system for tens of millions of users | Session | Code w/ Claude 2026