This session covers how memory and dreaming turn Claude Managed Agents into self-learning systems. It walks through design considerations for memory architectures and explains how dreaming verifies and enriches memory between agent sessions.

Demos and office hours run all day. Drop by for a demo between sessions, and sign up in advance for office hours. All times are in Japan Standard Time (JST).

A note on language: sessions run primarily in English, with some in Japanese (marked on the agenda). Live simultaneous interpretation is available in both directions throughout the event. Office hours are held in English.

08:00 – 09:00
Check-in and breakfast

09:00 – 10:00
Opening keynote · (Main stage) · Angela Jiang (Anthropic), Cat Wu (Anthropic), Dianne Penn (Anthropic), Katelyn Lesse (Anthropic)

10:00 – 10:30
Morning break

10:30 – 11:00
What's new in Claude Code · (Main stage) · Charmaine Lee (Anthropic)
Memory and dreaming for self-learning agents · (Breakout stage) · Mahesh Murag (Anthropic)

10:30 – 11:15
Picking the right model · (Workshop) · Rodrigo Olivares (Anthropic)

11:15 – 11:45
The expanding toolkit · (Breakout stage) · Jake Dejno (Anthropic)

11:30 – 12:15
Beyond the basics with Claude Code · (Workshop) · Sosuke Suzuki (Anthropic)

12:00 – 12:30
How to get to production faster with Claude Managed Agents · (Main stage) · Jess Yan (Anthropic), Michael Cohen (Anthropic), Yusuke Kaji (Rakuten Group, Inc.)
From "AI-assisted" to "AI-delegated": Redesigning the development process to standardize AI across the org · (Breakout stage // presented in Japanese) · Kohei Noguchi (CyberAgent, Inc. / MG-DX Inc.)

12:30 – 14:00
Lunch

12:30 – 13:15
Stop babysitting your agents · (Workshop) · Sid Bidasaria (Anthropic)

13:30 – 14:15
AI with Claude on AWS: From code to orchestration · (Workshop // presented in Japanese) · Kazuya Iwami (AWS)

13:50 – 14:20
Rakuten's AI-nization: Autonomy × empowerment · (Main stage // presented in Japanese) · Yusuke Kaji (Rakuten Group, Inc.)
The thinking lever · (Breakout stage) · Donny Greenberg (Anthropic)

14:30 – 15:15

14:35 – 15:05
Building an AI-native engineering organization at Mizuho · (Main stage // presented in Japanese) · Kentaro Someya (Mizuho Financial Group, Inc.), Tatsuto Fujii (Mizuho Financial Group, Inc.)
Running an AI-native engineering org · (Breakout stage) · Fiona Fung (Anthropic)

15:20 – 15:50
The capability curve · (Main stage) · Theo Chu (Anthropic)
Rebuilding SaaS for AI: Where the done-for-you experience finally began · (Breakout stage // presented in Japanese) · Ryu Yokoji (freee K.K.)

15:30 – 16:15
Build AI agents using Claude in Microsoft Foundry · (Workshop // presented in Japanese) · Madoka Chiyoda (Microsoft), Nobu Tanahashi (Microsoft)

16:05 – 16:35
How NRI picks models with business-task benchmarks: A continuous eval loop for enterprise adoption · (Main stage // presented in Japanese) · Yuki Kitamura (Nomura Research Institute, Ltd.)
Building with Claude on Google Cloud · (Breakout stage // presented in Japanese) · Ivan Nardini (Google Cloud), Kaz Sato (Google Cloud)

16:30 – 17:15
Build a proactive agent workflow with Claude Code · (Workshop) · Ash Prabaker (Anthropic), Christian Ryan (Anthropic)

16:50 – 17:20
Getting more out of the Claude Platform · (Main stage) · Brad Abrams (Anthropic), Rod Howarth (Anthropic)
Toward human-on-the-loop: How Mercari is transforming our software development into AI-native · (Breakout stage // presented in Japanese) · Yu Nakai (Mercari, Inc.)

17:30 – 18:15
The prompting playbook · (Workshop) · Hannah Moran (Anthropic)

17:35 – 18:05
The democratization of software development, and the future of the Japanese community · (Main stage // presented in Japanese) · Junichiro Tsuji (Anthropic)

18:00 – 20:00
Evening reception

Keynotes, demos, and conversations with the teams behind Claude. Recorded at Code w/ Claude 2026 Tokyo and ready to replay.