At Mercari, 100% of employees use AI and AI is involved in 70% of production code, yet expertise had become trapped in individual chat logs. Yu Nakai shares how Mercari built Agent-Spec Driven Development (ASDD) and an Agent Harness to shift from Human-in-the-Loop to Human-on-the-Loop. The shift lifted pull request (PR) throughput ~1.6x for engineers with high AI usage and turned agents tied to individuals into agents shared by teams across the software development lifecycle (SDLC).

Demos and office hours run all day. Drop by for a demo between sessions, and sign up in advance for office hours. All times are in Japan Standard Time (JST).

A note on language: sessions run primarily in English, with some in Japanese (marked on the agenda). Live simultaneous interpretation is available in both directions throughout the event. Office hours are held in English.

08:00 – 09:00
Check-in and breakfast

09:00 – 10:00
Opening keynote · Main stage · Angela Jiang (Anthropic), Cat Wu (Anthropic), Dianne Penn (Anthropic), Katelyn Lesse (Anthropic)

10:00 – 10:30
Morning break

10:30 – 11:00
What's new in Claude Code · Main stage · Charmaine Lee (Anthropic)
Memory and dreaming for self-learning agents · Breakout stage · Mahesh Murag (Anthropic)

10:30 – 11:15
Picking the right model · Workshop · Rodrigo Olivares (Anthropic)

11:15 – 11:45
The expanding toolkit · Breakout stage · Jake Dejno (Anthropic)

11:30 – 12:15
Beyond the basics with Claude Code · Workshop · Sosuke Suzuki (Anthropic)

12:00 – 12:30
How to get to production faster with Claude Managed Agents · Main stage · Jess Yan (Anthropic), Michael Cohen (Anthropic), Yusuke Kaji (Rakuten Group, Inc.)
From "AI-assisted" to "AI-delegated": Redesigning the development process to standardize AI across the org · Breakout stage, presented in Japanese · Kohei Noguchi (CyberAgent, Inc. / MG-DX Inc.)

12:30 – 14:00
Lunch

12:30 – 13:15
Stop babysitting your agents · Workshop · Sid Bidasaria (Anthropic)

13:30 – 14:15
AI with Claude on AWS: From code to orchestration · Workshop, presented in Japanese · Kazuya Iwami (AWS)

13:50 – 14:20
Rakuten's AI-nization: Autonomy × empowerment · Main stage, presented in Japanese · Yusuke Kaji (Rakuten Group, Inc.)
The thinking lever · Breakout stage · Donny Greenberg (Anthropic)

14:30 – 15:15

14:35 – 15:05
Building an AI-native engineering organization at Mizuho · Main stage, presented in Japanese · Kentaro Someya (Mizuho Financial Group, Inc.), Tatsuto Fujii (Mizuho Financial Group, Inc.)
Running an AI-native engineering org · Breakout stage · Fiona Fung (Anthropic)

15:20 – 15:50
The capability curve · Main stage · Theo Chu (Anthropic)
Rebuilding SaaS for AI: Where the done-for-you experience finally began · Breakout stage, presented in Japanese · Ryu Yokoji (freee K.K.)

15:30 – 16:15
Build AI agents using Claude in Microsoft Foundry · Workshop, presented in Japanese · Madoka Chiyoda (Microsoft), Nobu Tanahashi (Microsoft)

16:05 – 16:35
How NRI picks models with business-task benchmarks: A continuous eval loop for enterprise adoption · Main stage, presented in Japanese · Yuki Kitamura (Nomura Research Institute, Ltd.)
Building with Claude on Google Cloud · Breakout stage, presented in Japanese · Ivan Nardini (Google Cloud), Kaz Sato (Google Cloud)

16:30 – 17:15
Build a proactive agent workflow with Claude Code · Workshop · Ash Prabaker (Anthropic), Christian Ryan (Anthropic)

16:50 – 17:20
Getting more out of the Claude Platform · Main stage · Brad Abrams (Anthropic), Rod Howarth (Anthropic)
Toward human-on-the-loop: How Mercari is transforming our software development into AI-native · Breakout stage, presented in Japanese · Yu Nakai (Mercari, Inc.)

17:30 – 18:15
The prompting playbook · Workshop · Hannah Moran (Anthropic)

17:35 – 18:05
The democratization of software development, and the future of the Japanese community · Main stage, presented in Japanese · Junichiro Tsuji (Anthropic)

18:00 – 20:00
Evening reception

Keynotes, demos, and conversations with the teams behind Claude. Recorded at Code w/ Claude 2026 Tokyo and ready to replay.

Toward human-on-the-loop: How Mercari is transforming our software development into AI-native | Session | Code w/ Claude 2026