Mizuho Financial Group is redesigning its banking operations around AI, rather than using generative AI only for efficiency gains. Tatsuto Fujii and Kentaro Someya walk through the AI Oriented Architecture (AIOA) and agent platform they built to meet financial-grade governance and auditability requirements. Drawing on both management and development-floor perspectives, they share real examples of moving beyond proofs of concept (PoCs) with Claude Code, Skills, MCP, and a custom harness.

Demos and office hours run all day. Drop by for a demo between sessions, and sign up in advance for office hours. All times are in Japan Standard Time (JST).

A note on language. Sessions run primarily in English with some in Japanese (marked on the agenda), and live simultaneous interpretation is available in both directions throughout the event. Office hours are held in English.

08:00 – 09:00
Check-in and breakfast

09:00 – 10:00
Opening keynote · (Main stage) · Angela Jiang, Anthropic; Cat Wu, Anthropic; Dianne Penn, Anthropic; Katelyn Lesse, Anthropic

10:00 – 10:30
Morning break

10:30 – 11:00
What's new in Claude Code · (Main stage) · Charmaine Lee, Anthropic
Memory and dreaming for self-learning agents · (Breakout stage) · Mahesh Murag, Anthropic

10:30 – 11:15
Picking the right model · (Workshop) · Rodrigo Olivares, Anthropic

11:15 – 11:45
The expanding toolkit · (Breakout stage) · Jake Dejno, Anthropic

11:30 – 12:15
Beyond the basics with Claude Code · (Workshop) · Sosuke Suzuki, Anthropic

12:00 – 12:30
How to get to production faster with Claude Managed Agents · (Main stage) · Jess Yan, Anthropic; Michael Cohen, Anthropic; Yusuke Kaji, Rakuten Group, Inc.
From "AI-assisted" to "AI-delegated": Redesigning the development process to standardize AI across the org · (Breakout stage // presented in Japanese) · Kohei Noguchi, CyberAgent, Inc. / MG-DX Inc.

12:30 – 14:00
Lunch

12:30 – 13:15
Stop babysitting your agents · (Workshop) · Sid Bidasaria, Anthropic

13:30 – 14:15
AI with Claude on AWS: From code to orchestration · (Workshop // presented in Japanese) · Kazuya Iwami, AWS

13:50 – 14:20
Rakuten's AI-nization: Autonomy × empowerment · (Main stage // presented in Japanese) · Yusuke Kaji, Rakuten Group, Inc.
The thinking lever · (Breakout stage) · Donny Greenberg, Anthropic

14:30 – 15:15

14:35 – 15:05
Building an AI-native engineering organization at Mizuho · (Main stage // presented in Japanese) · Kentaro Someya, Mizuho Financial Group, Inc.; Tatsuto Fujii, Mizuho Financial Group, Inc.
Running an AI-native engineering org · (Breakout stage) · Fiona Fung, Anthropic

15:20 – 15:50
The capability curve · (Main stage) · Theo Chu, Anthropic
Rebuilding SaaS for AI: Where the done-for-you experience finally began · (Breakout stage // presented in Japanese) · Ryu Yokoji, freee K.K.

15:30 – 16:15
Build AI agents using Claude in Microsoft Foundry · (Workshop // presented in Japanese) · Madoka Chiyoda, Microsoft; Nobu Tanahashi, Microsoft

16:05 – 16:35
How NRI picks models with business-task benchmarks: A continuous eval loop for enterprise adoption · (Main stage // presented in Japanese) · Yuki Kitamura, Nomura Research Institute, Ltd.
Building with Claude on Google Cloud · (Breakout stage // presented in Japanese) · Ivan Nardini, Google Cloud; Kaz Sato, Google Cloud

16:30 – 17:15
Build a proactive agent workflow with Claude Code · (Workshop) · Ash Prabaker, Anthropic; Christian Ryan, Anthropic

16:50 – 17:20
Getting more out of the Claude Platform · (Main stage) · Brad Abrams, Anthropic; Rod Howarth, Anthropic
Toward human-on-the-loop: How Mercari is transforming our software development into AI-native · (Breakout stage // presented in Japanese) · Yu Nakai, Mercari, Inc.

17:30 – 18:15
The prompting playbook · (Workshop) · Hannah Moran, Anthropic

17:35 – 18:05
The democratization of software development, and the future of the Japanese community · (Main stage // presented in Japanese) · Junichiro Tsuji, Anthropic

18:00 – 20:00
Evening reception

Keynotes, demos, and conversations with the teams behind Claude. Recorded at Code w/ Claude 2026 Tokyo and ready to replay.