NRI runs continuous, business-perspective model evaluations across industries and business types, going beyond standard LLM benchmarks to give clients the right model with each release. NRI has assessed Claude's enterprise suitability from the earliest stages and became one of Japan's first certified Amazon Bedrock resellers. Yuki Kitamura, General Manager, shares NRI's evaluation-first approach, including frameworks for evaluation-driven design in the agentic era.

Demos and office hours run all day. Drop by for a demo between sessions, and sign up in advance for office hours. All times are in Japan Standard Time (JST).

A note on language: sessions run primarily in English, with some in Japanese (marked on the agenda). Live simultaneous interpretation is available in both directions throughout the event. Office hours are held in English.

08:00 – 09:00
Check-in and breakfast
09:00 – 10:00
Opening keynote · (Main stage) · Angela Jiang (Anthropic), Cat Wu (Anthropic), Dianne Penn (Anthropic), Katelyn Lesse (Anthropic)
10:00 – 10:30
Morning break
10:30 – 11:00
What's new in Claude Code · (Main stage) · Charmaine Lee (Anthropic)
Memory and dreaming for self-learning agents · (Breakout stage) · Mahesh Murag (Anthropic)
10:30 – 11:15
Picking the right model · (Workshop) · Rodrigo Olivares (Anthropic)
11:15 – 11:45
The expanding toolkit · (Breakout stage) · Jake Dejno (Anthropic)
11:30 – 12:15
Beyond the basics with Claude Code · (Workshop) · Sosuke Suzuki (Anthropic)
12:00 – 12:30
How to get to production faster with Claude Managed Agents · (Main stage) · Jess Yan (Anthropic), Michael Cohen (Anthropic), Yusuke Kaji (Rakuten Group, Inc.)
From "AI-assisted" to "AI-delegated": Redesigning the development process to standardize AI across the org · (Breakout stage // presented in Japanese) · Kohei Noguchi (CyberAgent, Inc. / MG-DX Inc.)
12:30 – 14:00
Lunch
12:30 – 13:15
Stop babysitting your agents · (Workshop) · Sid Bidasaria (Anthropic)
13:30 – 14:15
AI with Claude on AWS: From code to orchestration · (Workshop // presented in Japanese) · Kazuya Iwami (AWS)
13:50 – 14:20
Rakuten's AI-nization: Autonomy × empowerment · (Main stage // presented in Japanese) · Yusuke Kaji (Rakuten Group, Inc.)
The thinking lever · (Breakout stage) · Donny Greenberg (Anthropic)
14:30 – 15:15
14:35 – 15:05
Building an AI-native engineering organization at Mizuho · (Main stage // presented in Japanese) · Kentaro Someya (Mizuho Financial Group, Inc.), Tatsuto Fujii (Mizuho Financial Group, Inc.)
Running an AI-native engineering org · (Breakout stage) · Fiona Fung (Anthropic)
15:20 – 15:50
The capability curve · (Main stage) · Theo Chu (Anthropic)
Rebuilding SaaS for AI: Where the done-for-you experience finally began · (Breakout stage // presented in Japanese) · Ryu Yokoji (freee K.K.)
15:30 – 16:15
Build AI agents using Claude in Microsoft Foundry · (Workshop // presented in Japanese) · Madoka Chiyoda (Microsoft), Nobu Tanahashi (Microsoft)
16:05 – 16:35
How NRI picks models with business-task benchmarks: A continuous eval loop for enterprise adoption · (Main stage // presented in Japanese) · Yuki Kitamura (Nomura Research Institute, Ltd.)
Building with Claude on Google Cloud · (Breakout stage // presented in Japanese) · Ivan Nardini (Google Cloud), Kaz Sato (Google Cloud)
16:30 – 17:15
Build a proactive agent workflow with Claude Code · (Workshop) · Ash Prabaker (Anthropic), Christian Ryan (Anthropic)
16:50 – 17:20
Getting more out of the Claude Platform · (Main stage) · Brad Abrams (Anthropic), Rod Howarth (Anthropic)
Toward human-on-the-loop: How Mercari is transforming our software development into AI-native · (Breakout stage // presented in Japanese) · Yu Nakai (Mercari, Inc.)
17:30 – 18:15
The prompting playbook · (Workshop) · Hannah Moran (Anthropic)
17:35 – 18:05
The democratization of software development, and the future of the Japanese community · (Main stage // presented in Japanese) · Junichiro Tsuji (Anthropic)
18:00 – 20:00
Evening reception

Keynotes, demos, and conversations with the teams behind Claude. Recorded at Code w/ Claude 2026 Tokyo and ready to replay.

How NRI picks models with business-task benchmarks: A continuous eval loop for enterprise adoption | Session | Code w/ Claude 2026