Demos and office hours run all day. Drop by for a demo between sessions, and sign up in advance for office hours. All times are in Japan Standard Time (JST).

A note on language: sessions run primarily in English, with some in Japanese (marked on the agenda). Live simultaneous interpretation is available in both directions throughout the event. Office hours are held in English.

08:00 – 09:00
Check-in and breakfast

09:00 – 10:00
Opening keynote · (Main stage) · Angela Jiang (Anthropic), Cat Wu (Anthropic), Dianne Penn (Anthropic), Katelyn Lesse (Anthropic)

10:00 – 10:30
Morning break

10:30 – 11:00
What's new in Claude Code · (Main stage) · Charmaine Lee (Anthropic)
Memory and dreaming for self-learning agents · (Breakout stage) · Mahesh Murag (Anthropic)

10:30 – 11:15
Picking the right model · (Workshop) · Rodrigo Olivares (Anthropic)

11:15 – 11:45
The expanding toolkit · (Breakout stage) · Jake Dejno (Anthropic)

11:30 – 12:15
Beyond the basics with Claude Code · (Workshop) · Sosuke Suzuki (Anthropic)

12:00 – 12:30
How to get to production faster with Claude Managed Agents · (Main stage) · Jess Yan (Anthropic), Michael Cohen (Anthropic), Yusuke Kaji (Rakuten Group, Inc.)
From "AI-assisted" to "AI-delegated": Redesigning the development process to standardize AI across the org · (Breakout stage // presented in Japanese) · Kohei Noguchi (CyberAgent, Inc. / MG-DX Inc.)

12:30 – 14:00
Lunch

12:30 – 13:15
Stop babysitting your agents · (Workshop) · Sid Bidasaria (Anthropic)

13:30 – 14:15
AI with Claude on AWS: From code to orchestration · (Workshop // presented in Japanese) · Kazuya Iwami (AWS)

13:50 – 14:20
Rakuten's AI-nization: Autonomy × empowerment · (Main stage // presented in Japanese) · Yusuke Kaji (Rakuten Group, Inc.)
The thinking lever · (Breakout stage) · Donny Greenberg (Anthropic)

14:30 – 15:15

14:35 – 15:05
Building an AI-native engineering organization at Mizuho · (Main stage // presented in Japanese) · Kentaro Someya (Mizuho Financial Group, Inc.), Tatsuto Fujii (Mizuho Financial Group, Inc.)
Running an AI-native engineering org · (Breakout stage) · Fiona Fung (Anthropic)

15:20 – 15:50
The capability curve · (Main stage) · Theo Chu (Anthropic)
Rebuilding SaaS for AI: Where the done-for-you experience finally began · (Breakout stage // presented in Japanese) · Ryu Yokoji (freee K.K.)

15:30 – 16:15
Build AI agents using Claude in Microsoft Foundry · (Workshop // presented in Japanese) · Madoka Chiyoda (Microsoft), Nobu Tanahashi (Microsoft)

16:05 – 16:35
How NRI picks models with business-task benchmarks: A continuous eval loop for enterprise adoption · (Main stage // presented in Japanese) · Yuki Kitamura (Nomura Research Institute, Ltd.)
Building with Claude on Google Cloud · (Breakout stage // presented in Japanese) · Ivan Nardini (Google Cloud), Kaz Sato (Google Cloud)

16:30 – 17:15
Build a proactive agent workflow with Claude Code · (Workshop) · Ash Prabaker (Anthropic), Christian Ryan (Anthropic)

16:50 – 17:20
Getting more out of the Claude Platform · (Main stage) · Brad Abrams (Anthropic), Rod Howarth (Anthropic)
Toward human-on-the-loop: How Mercari is transforming our software development into AI-native · (Breakout stage // presented in Japanese) · Yu Nakai (Mercari, Inc.)

17:30 – 18:15
The prompting playbook · (Workshop) · Hannah Moran (Anthropic)

17:35 – 18:05
The democratization of software development, and the future of the Japanese community · (Main stage // presented in Japanese) · Junichiro Tsuji (Anthropic)

18:00 – 20:00
Evening reception

Keynotes, demos, and conversations with the teams behind Claude. Recorded at Code w/ Claude 2026 Tokyo and ready to replay.