Hands-on techniques for testing and comparing models against your use case, so you can make a confident call each time a new release ships.

Demos and office hours run all day. Drop by for a demo between sessions, and sign up in advance for office hours. All times are in Japan Standard Time (JST).

A note on language. Sessions run primarily in English with some in Japanese (marked on the agenda), and live simultaneous interpretation is available in both directions throughout the event. Office hours are held in English.

08:00 – 09:00
Check-in and breakfast
09:00 – 10:00
Opening keynote · (Main stage) · Angela Jiang (Anthropic), Cat Wu (Anthropic), Dianne Penn (Anthropic), Katelyn Lesse (Anthropic)
10:00 – 10:30
Morning break
10:30 – 11:00
What's new in Claude Code · (Main stage) · Charmaine Lee (Anthropic)
Memory and dreaming for self-learning agents · (Breakout stage) · Mahesh Murag (Anthropic)
10:30 – 11:15
Picking the right model · (Workshop) · Rodrigo Olivares (Anthropic)
11:15 – 11:45
The expanding toolkit · (Breakout stage) · Jake Dejno (Anthropic)
11:30 – 12:15
Beyond the basics with Claude Code · (Workshop) · Sosuke Suzuki (Anthropic)
12:00 – 12:30
How to get to production faster with Claude Managed Agents · (Main stage) · Jess Yan (Anthropic), Michael Cohen (Anthropic), Yusuke Kaji (Rakuten Group, Inc.)
From "AI-assisted" to "AI-delegated": Redesigning the development process to standardize AI across the org · (Breakout stage // presented in Japanese) · Kohei Noguchi (CyberAgent, Inc. / MG-DX Inc.)
12:30 – 14:00
Lunch
12:30 – 13:15
Stop babysitting your agents · (Workshop) · Sid Bidasaria (Anthropic)
13:30 – 14:15
AI with Claude on AWS: From code to orchestration · (Workshop // presented in Japanese) · Kazuya Iwami (AWS)
13:50 – 14:20
Rakuten's AI-nization: Autonomy × empowerment · (Main stage // presented in Japanese) · Yusuke Kaji (Rakuten Group, Inc.)
The thinking lever · (Breakout stage) · Donny Greenberg (Anthropic)
14:30 – 15:15
14:35 – 15:05
Building an AI-native engineering organization at Mizuho · (Main stage // presented in Japanese) · Kentaro Someya (Mizuho Financial Group, Inc.), Tatsuto Fujii (Mizuho Financial Group, Inc.)
Running an AI-native engineering org · (Breakout stage) · Fiona Fung (Anthropic)
15:20 – 15:50
The capability curve · (Main stage) · Theo Chu (Anthropic)
Rebuilding SaaS for AI: Where the done-for-you experience finally began · (Breakout stage // presented in Japanese) · Ryu Yokoji (freee K.K.)
15:30 – 16:15
Build AI agents using Claude in Microsoft Foundry · (Workshop // presented in Japanese) · Madoka Chiyoda (Microsoft), Nobu Tanahashi (Microsoft)
16:05 – 16:35
How NRI picks models with business-task benchmarks: A continuous eval loop for enterprise adoption · (Main stage // presented in Japanese) · Yuki Kitamura (Nomura Research Institute, Ltd.)
Building with Claude on Google Cloud · (Breakout stage // presented in Japanese) · Ivan Nardini (Google Cloud), Kaz Sato (Google Cloud)
16:30 – 17:15
Build a proactive agent workflow with Claude Code · (Workshop) · Ash Prabaker (Anthropic), Christian Ryan (Anthropic)
16:50 – 17:20
Getting more out of the Claude Platform · (Main stage) · Brad Abrams (Anthropic), Rod Howarth (Anthropic)
Toward human-on-the-loop: How Mercari is transforming our software development into AI-native · (Breakout stage // presented in Japanese) · Yu Nakai (Mercari, Inc.)
17:30 – 18:15
The prompting playbook · (Workshop) · Hannah Moran (Anthropic)
17:35 – 18:05
The democratization of software development, and the future of the Japanese community · (Main stage // presented in Japanese) · Junichiro Tsuji (Anthropic)
18:00 – 20:00
Evening reception

Keynotes, demos, and conversations with the teams behind Claude. Recorded at Code w/ Claude 2026 Tokyo and ready to replay.