Routines turn Claude Code into a proactive teammate that reads your repo and opens a PR before you've opened your laptop. You'll see a routine built end to end, learn the trigger, context, and steering decisions behind any routine, and walk out a single /schedule command away from your first.

Demos and office hours run all day. Drop by for a demo between sessions, and sign up in advance for office hours. All times are in Japan Standard Time (JST).

A note on language: sessions run primarily in English, with some in Japanese (marked on the agenda). Live simultaneous interpretation is available in both directions throughout the event. Office hours are held in English.

08:00 – 09:00
Check-in and breakfast
09:00 – 10:00
Opening keynote · (Main stage) · Angela Jiang (Anthropic), Cat Wu (Anthropic), Dianne Penn (Anthropic), Katelyn Lesse (Anthropic)
10:00 – 10:30
Morning break
10:30 – 11:00
What's new in Claude Code · (Main stage) · Charmaine Lee (Anthropic)
Memory and dreaming for self-learning agents · (Breakout stage) · Mahesh Murag (Anthropic)
10:30 – 11:15
Picking the right model · (Workshop) · Rodrigo Olivares (Anthropic)
11:15 – 11:45
The expanding toolkit · (Breakout stage) · Jake Dejno (Anthropic)
11:30 – 12:15
Beyond the basics with Claude Code · (Workshop) · Sosuke Suzuki (Anthropic)
12:00 – 12:30
How to get to production faster with Claude Managed Agents · (Main stage) · Jess Yan (Anthropic), Michael Cohen (Anthropic), Yusuke Kaji (Rakuten Group, Inc.)
From "AI-assisted" to "AI-delegated": Redesigning the development process to standardize AI across the org · (Breakout stage // presented in Japanese) · Kohei Noguchi (CyberAgent, Inc. / MG-DX Inc.)
12:30 – 14:00
Lunch
12:30 – 13:15
Stop babysitting your agents · (Workshop) · Sid Bidasaria (Anthropic)
13:30 – 14:15
AI with Claude on AWS: From code to orchestration · (Workshop // presented in Japanese) · Kazuya Iwami (AWS)
13:50 – 14:20
Rakuten's AI-nization: Autonomy × empowerment · (Main stage // presented in Japanese) · Yusuke Kaji (Rakuten Group, Inc.)
The thinking lever · (Breakout stage) · Donny Greenberg (Anthropic)
14:30 – 15:15
14:35 – 15:05
Building an AI-native engineering organization at Mizuho · (Main stage // presented in Japanese) · Kentaro Someya (Mizuho Financial Group, Inc.), Tatsuto Fujii (Mizuho Financial Group, Inc.)
Running an AI-native engineering org · (Breakout stage) · Fiona Fung (Anthropic)
15:20 – 15:50
The capability curve · (Main stage) · Theo Chu (Anthropic)
Rebuilding SaaS for AI: Where the done-for-you experience finally began · (Breakout stage // presented in Japanese) · Ryu Yokoji (freee K.K.)
15:30 – 16:15
Build AI agents using Claude in Microsoft Foundry · (Workshop // presented in Japanese) · Madoka Chiyoda (Microsoft), Nobu Tanahashi (Microsoft)
16:05 – 16:35
How NRI picks models with business-task benchmarks: A continuous eval loop for enterprise adoption · (Main stage // presented in Japanese) · Yuki Kitamura (Nomura Research Institute, Ltd.)
Building with Claude on Google Cloud · (Breakout stage // presented in Japanese) · Ivan Nardini (Google Cloud), Kaz Sato (Google Cloud)
16:30 – 17:15
Build a proactive agent workflow with Claude Code · (Workshop) · Ash Prabaker (Anthropic), Christian Ryan (Anthropic)
16:50 – 17:20
Getting more out of the Claude Platform · (Main stage) · Brad Abrams (Anthropic), Rod Howarth (Anthropic)
Toward human-on-the-loop: How Mercari is transforming our software development into AI-native · (Breakout stage // presented in Japanese) · Yu Nakai (Mercari, Inc.)
17:30 – 18:15
The prompting playbook · (Workshop) · Hannah Moran (Anthropic)
17:35 – 18:05
The democratization of software development, and the future of the Japanese community · (Main stage // presented in Japanese) · Junichiro Tsuji (Anthropic)
18:00 – 20:00
Evening reception

Keynotes, demos, and conversations with the teams behind Claude. Recorded at Code w/ Claude 2026 Tokyo and ready to replay.