At Rakuten, we assess the value of AI agents along two dimensions: how autonomously an agent can run, and how broadly it can empower people across our business. Drawing on real examples from production, this session shares the wins and challenges we've encountered while driving AI-nization across the company: how we evaluate models to maximize business value, why the ceiling is set by how work is structured rather than by model intelligence, and how we turn AI memory into a corporate asset.

Demos and office hours run all day. Drop by for a demo between sessions. Sign up in advance for office hours. All times in Japan Standard Time (JST).

A note on language. Sessions run primarily in English with some in Japanese (marked on the agenda), and live simultaneous interpretation is available in both directions throughout the event. Office hours are held in English.

08:00 – 09:00
Check-in and breakfast
09:00 – 10:00
Opening keynote · (Main stage) · Angela Jiang (Anthropic), Cat Wu (Anthropic), Dianne Penn (Anthropic), Katelyn Lesse (Anthropic)
10:00 – 10:30
Morning break
10:30 – 11:00
What's new in Claude Code · (Main stage) · Charmaine Lee (Anthropic)
Memory and dreaming for self-learning agents · (Breakout stage) · Mahesh Murag (Anthropic)
10:30 – 11:15
Picking the right model · (Workshop) · Rodrigo Olivares (Anthropic)
11:15 – 11:45
The expanding toolkit · (Breakout stage) · Jake Dejno (Anthropic)
11:30 – 12:15
Beyond the basics with Claude Code · (Workshop) · Sosuke Suzuki (Anthropic)
12:00 – 12:30
How to get to production faster with Claude Managed Agents · (Main stage) · Jess Yan (Anthropic), Michael Cohen (Anthropic), Yusuke Kaji (Rakuten Group, Inc.)
From "AI-assisted" to "AI-delegated": Redesigning the development process to standardize AI across the org · (Breakout stage // presented in Japanese) · Kohei Noguchi (CyberAgent, Inc. / MG-DX Inc.)
12:30 – 14:00
Lunch
12:30 – 13:15
Stop babysitting your agents · (Workshop) · Sid Bidasaria (Anthropic)
13:30 – 14:15
AI with Claude on AWS: From code to orchestration · (Workshop // presented in Japanese) · Kazuya Iwami (AWS)
13:50 – 14:20
Rakuten's AI-nization: Autonomy × empowerment · (Main stage // presented in Japanese) · Yusuke Kaji (Rakuten Group, Inc.)
The thinking lever · (Breakout stage) · Donny Greenberg (Anthropic)
14:30 – 15:15
14:35 – 15:05
Building an AI-native engineering organization at Mizuho · (Main stage // presented in Japanese) · Kentaro Someya (Mizuho Financial Group, Inc.), Tatsuto Fujii (Mizuho Financial Group, Inc.)
Running an AI-native engineering org · (Breakout stage) · Fiona Fung (Anthropic)
15:20 – 15:50
The capability curve · (Main stage) · Theo Chu (Anthropic)
Rebuilding SaaS for AI: Where the done-for-you experience finally began · (Breakout stage // presented in Japanese) · Ryu Yokoji (freee K.K.)
15:30 – 16:15
Build AI agents using Claude in Microsoft Foundry · (Workshop // presented in Japanese) · Madoka Chiyoda (Microsoft), Nobu Tanahashi (Microsoft)
16:05 – 16:35
How NRI picks models with business-task benchmarks: A continuous eval loop for enterprise adoption · (Main stage // presented in Japanese) · Yuki Kitamura (Nomura Research Institute, Ltd.)
Building with Claude on Google Cloud · (Breakout stage // presented in Japanese) · Ivan Nardini (Google Cloud), Kaz Sato (Google Cloud)
16:30 – 17:15
Build a proactive agent workflow with Claude Code · (Workshop) · Ash Prabaker (Anthropic), Christian Ryan (Anthropic)
16:50 – 17:20
Getting more out of the Claude Platform · (Main stage) · Brad Abrams (Anthropic), Rod Howarth (Anthropic)
Toward human-on-the-loop: How Mercari is transforming our software development into AI-native · (Breakout stage // presented in Japanese) · Yu Nakai (Mercari, Inc.)
17:30 – 18:15
The prompting playbook · (Workshop) · Hannah Moran (Anthropic)
17:35 – 18:05
The democratization of software development, and the future of the Japanese community · (Main stage // presented in Japanese) · Junichiro Tsuji (Anthropic)
18:00 – 20:00
Evening reception

Keynotes, demos, and conversations with the teams behind Claude. Recorded at Code w/ Claude 2026 Tokyo and ready to replay.