When agentic coding goes from an individual tool to an org-wide default, the tool isn't the hard part; your processes are. Fiona Fung, Leader for Engineering and Product for Claude Code and Cowork, walks through how the bottlenecks at Anthropic (review, ownership, hiring) changed and which norms we rewrote to keep shipping.

Demos and office hours run all day. Drop by for a demo between sessions, and sign up in advance for office hours. All times are in Japan Standard Time (JST).

A note on language: sessions run primarily in English, with some in Japanese (marked on the agenda), and live simultaneous interpretation is available in both directions throughout the event. Office hours are held in English.

08:00 – 09:00
Check-in and breakfast

09:00 – 10:00
Opening keynote · (Main stage) · Angela Jiang (Anthropic), Cat Wu (Anthropic), Dianne Penn (Anthropic), Katelyn Lesse (Anthropic)

10:00 – 10:30
Morning break

10:30 – 11:00
What's new in Claude Code · (Main stage) · Charmaine Lee (Anthropic)
Memory and dreaming for self-learning agents · (Breakout stage) · Mahesh Murag (Anthropic)

10:30 – 11:15
Picking the right model · (Workshop) · Rodrigo Olivares (Anthropic)

11:15 – 11:45
The expanding toolkit · (Breakout stage) · Jake Dejno (Anthropic)

11:30 – 12:15
Beyond the basics with Claude Code · (Workshop) · Sosuke Suzuki (Anthropic)

12:00 – 12:30
How to get to production faster with Claude Managed Agents · (Main stage) · Jess Yan (Anthropic), Michael Cohen (Anthropic), Yusuke Kaji (Rakuten Group, Inc.)
From "AI-assisted" to "AI-delegated": Redesigning the development process to standardize AI across the org · (Breakout stage // presented in Japanese) · Kohei Noguchi (CyberAgent, Inc. / MG-DX Inc.)

12:30 – 14:00
Lunch

12:30 – 13:15
Stop babysitting your agents · (Workshop) · Sid Bidasaria (Anthropic)

13:30 – 14:15
AI with Claude on AWS: From code to orchestration · (Workshop // presented in Japanese) · Kazuya Iwami (AWS)

13:50 – 14:20
Rakuten's AI-nization: Autonomy × empowerment · (Main stage // presented in Japanese) · Yusuke Kaji (Rakuten Group, Inc.)
The thinking lever · (Breakout stage) · Donny Greenberg (Anthropic)

14:30 – 15:15

14:35 – 15:05
Building an AI-native engineering organization at Mizuho · (Main stage // presented in Japanese) · Kentaro Someya (Mizuho Financial Group, Inc.), Tatsuto Fujii (Mizuho Financial Group, Inc.)
Running an AI-native engineering org · (Breakout stage) · Fiona Fung (Anthropic)

15:20 – 15:50
The capability curve · (Main stage) · Theo Chu (Anthropic)
Rebuilding SaaS for AI: Where the done-for-you experience finally began · (Breakout stage // presented in Japanese) · Ryu Yokoji (freee K.K.)

15:30 – 16:15
Build AI agents using Claude in Microsoft Foundry · (Workshop // presented in Japanese) · Madoka Chiyoda (Microsoft), Nobu Tanahashi (Microsoft)

16:05 – 16:35
How NRI picks models with business-task benchmarks: A continuous eval loop for enterprise adoption · (Main stage // presented in Japanese) · Yuki Kitamura (Nomura Research Institute, Ltd.)
Building with Claude on Google Cloud · (Breakout stage // presented in Japanese) · Ivan Nardini (Google Cloud), Kaz Sato (Google Cloud)

16:30 – 17:15
Build a proactive agent workflow with Claude Code · (Workshop) · Ash Prabaker (Anthropic), Christian Ryan (Anthropic)

16:50 – 17:20
Getting more out of the Claude Platform · (Main stage) · Brad Abrams (Anthropic), Rod Howarth (Anthropic)
Toward human-on-the-loop: How Mercari is transforming our software development into AI-native · (Breakout stage // presented in Japanese) · Yu Nakai (Mercari, Inc.)

17:30 – 18:15
The prompting playbook · (Workshop) · Hannah Moran (Anthropic)

17:35 – 18:05
The democratization of software development, and the future of the Japanese community · (Main stage // presented in Japanese) · Junichiro Tsuji (Anthropic)

18:00 – 20:00
Evening reception

Keynotes, demos, and conversations with the teams behind Claude. Recorded at Code w/ Claude 2026 Tokyo and ready to replay.