Stop babysitting your AI and start orchestrating it. A walkthrough of the workflows Claude Code engineers use to get the most out of the agent.

Demos and office hours run all day. Drop by for a demo between sessions, and sign up in advance for office hours. All times are in Japan Standard Time (JST).

A note on language: sessions run primarily in English, with some in Japanese (marked on the agenda). Live simultaneous interpretation is available in both directions throughout the event. Office hours are held in English.

08:00 – 09:00
Check-in and breakfast
09:00 – 10:00
Opening keynote · (Main stage) · Angela Jiang (Anthropic), Cat Wu (Anthropic), Dianne Penn (Anthropic), Katelyn Lesse (Anthropic)
10:00 – 10:30
Morning break
10:30 – 11:00
What's new in Claude Code · (Main stage) · Charmaine Lee (Anthropic)
Memory and dreaming for self-learning agents · (Breakout stage) · Mahesh Murag (Anthropic)
10:30 – 11:15
Picking the right model · (Workshop) · Rodrigo Olivares (Anthropic)
11:15 – 11:45
The expanding toolkit · (Breakout stage) · Jake Dejno (Anthropic)
11:30 – 12:15
Beyond the basics with Claude Code · (Workshop) · Sosuke Suzuki (Anthropic)
12:00 – 12:30
How to get to production faster with Claude Managed Agents · (Main stage) · Jess Yan (Anthropic), Michael Cohen (Anthropic), Yusuke Kaji (Rakuten Group, Inc.)
From "AI-assisted" to "AI-delegated": Redesigning the development process to standardize AI across the org · (Breakout stage // presented in Japanese) · Kohei Noguchi (CyberAgent, Inc. / MG-DX Inc.)
12:30 – 14:00
Lunch
12:30 – 13:15
Stop babysitting your agents · (Workshop) · Sid Bidasaria (Anthropic)
13:30 – 14:15
AI with Claude on AWS: From code to orchestration · (Workshop // presented in Japanese) · Kazuya Iwami (AWS)
13:50 – 14:20
Rakuten's AI-nization: Autonomy × empowerment · (Main stage // presented in Japanese) · Yusuke Kaji (Rakuten Group, Inc.)
The thinking lever · (Breakout stage) · Donny Greenberg (Anthropic)
14:30 – 15:15
14:35 – 15:05
Building an AI-native engineering organization at Mizuho · (Main stage // presented in Japanese) · Kentaro Someya (Mizuho Financial Group, Inc.), Tatsuto Fujii (Mizuho Financial Group, Inc.)
Running an AI-native engineering org · (Breakout stage) · Fiona Fung (Anthropic)
15:20 – 15:50
The capability curve · (Main stage) · Theo Chu (Anthropic)
Rebuilding SaaS for AI: Where the done-for-you experience finally began · (Breakout stage // presented in Japanese) · Ryu Yokoji (freee K.K.)
15:30 – 16:15
Build AI agents using Claude in Microsoft Foundry · (Workshop // presented in Japanese) · Madoka Chiyoda (Microsoft), Nobu Tanahashi (Microsoft)
16:05 – 16:35
How NRI picks models with business-task benchmarks: A continuous eval loop for enterprise adoption · (Main stage // presented in Japanese) · Yuki Kitamura (Nomura Research Institute, Ltd.)
Building with Claude on Google Cloud · (Breakout stage // presented in Japanese) · Ivan Nardini (Google Cloud), Kaz Sato (Google Cloud)
16:30 – 17:15
Build a proactive agent workflow with Claude Code · (Workshop) · Ash Prabaker (Anthropic), Christian Ryan (Anthropic)
16:50 – 17:20
Getting more out of the Claude Platform · (Main stage) · Brad Abrams (Anthropic), Rod Howarth (Anthropic)
Toward human-on-the-loop: How Mercari is transforming our software development into AI-native · (Breakout stage // presented in Japanese) · Yu Nakai (Mercari, Inc.)
17:30 – 18:15
The prompting playbook · (Workshop) · Hannah Moran (Anthropic)
17:35 – 18:05
The democratization of software development, and the future of the Japanese community · (Main stage // presented in Japanese) · Junichiro Tsuji (Anthropic)
18:00 – 20:00
Evening reception

Keynotes, demos, and conversations with the teams behind Claude. Recorded at Code w/ Claude 2026 Tokyo and ready to replay.