Frontier models are getting more capable, fast. Where the curve is going, and what it means for developers building on Claude.

Demos and office hours run all day. Drop by for a demo between sessions. Sign up in advance for office hours. All times in Japan Standard Time (JST).

A note on language. Sessions run primarily in English with some in Japanese (marked on the agenda), and live simultaneous interpretation is available in both directions throughout the event. Office hours are held in English.

08:00 – 09:00
Check-in and breakfast

09:00 – 10:00
Opening keynote · (Main stage) · Angela Jiang (Anthropic), Cat Wu (Anthropic), Dianne Penn (Anthropic), Katelyn Lesse (Anthropic)

10:00 – 10:30
Morning break

10:30 – 11:00
What's new in Claude Code · (Main stage) · Charmaine Lee (Anthropic)
Memory and dreaming for self-learning agents · (Breakout stage) · Mahesh Murag (Anthropic)

10:30 – 11:15
Picking the right model · (Workshop) · Rodrigo Olivares (Anthropic)

11:15 – 11:45
The expanding toolkit · (Breakout stage) · Jake Dejno (Anthropic)

11:30 – 12:15
Beyond the basics with Claude Code · (Workshop) · Sosuke Suzuki (Anthropic)

12:00 – 12:30
How to get to production faster with Claude Managed Agents · (Main stage) · Jess Yan (Anthropic), Michael Cohen (Anthropic), Yusuke Kaji (Rakuten Group, Inc.)
From "AI-assisted" to "AI-delegated": Redesigning the development process to standardize AI across the org · (Breakout stage // presented in Japanese) · Kohei Noguchi (CyberAgent, Inc. / MG-DX Inc.)

12:30 – 14:00
Lunch

12:30 – 13:15
Stop babysitting your agents · (Workshop) · Sid Bidasaria (Anthropic)

13:30 – 14:15
AI with Claude on AWS: From code to orchestration · (Workshop // presented in Japanese) · Kazuya Iwami (AWS)

13:50 – 14:20
Rakuten's AI-nization: Autonomy × empowerment · (Main stage // presented in Japanese) · Yusuke Kaji (Rakuten Group, Inc.)
The thinking lever · (Breakout stage) · Donny Greenberg (Anthropic)

14:30 – 15:15

14:35 – 15:05
Building an AI-native engineering organization at Mizuho · (Main stage // presented in Japanese) · Kentaro Someya (Mizuho Financial Group, Inc.), Tatsuto Fujii (Mizuho Financial Group, Inc.)
Running an AI-native engineering org · (Breakout stage) · Fiona Fung (Anthropic)

15:20 – 15:50
The capability curve · (Main stage) · Theo Chu (Anthropic)
Rebuilding SaaS for AI: Where the done-for-you experience finally began · (Breakout stage // presented in Japanese) · Ryu Yokoji (freee K.K.)

15:30 – 16:15
Build AI agents using Claude in Microsoft Foundry · (Workshop // presented in Japanese) · Madoka Chiyoda (Microsoft), Nobu Tanahashi (Microsoft)

16:05 – 16:35
How NRI picks models with business-task benchmarks: A continuous eval loop for enterprise adoption · (Main stage // presented in Japanese) · Yuki Kitamura (Nomura Research Institute, Ltd.)
Building with Claude on Google Cloud · (Breakout stage // presented in Japanese) · Ivan Nardini (Google Cloud), Kaz Sato (Google Cloud)

16:30 – 17:15
Build a proactive agent workflow with Claude Code · (Workshop) · Ash Prabaker (Anthropic), Christian Ryan (Anthropic)

16:50 – 17:20
Getting more out of the Claude Platform · (Main stage) · Brad Abrams (Anthropic), Rod Howarth (Anthropic)
Toward human-on-the-loop: How Mercari is transforming our software development into AI-native · (Breakout stage // presented in Japanese) · Yu Nakai (Mercari, Inc.)

17:30 – 18:15
The prompting playbook · (Workshop) · Hannah Moran (Anthropic)

17:35 – 18:05
The democratization of software development, and the future of the Japanese community · (Main stage // presented in Japanese) · Junichiro Tsuji (Anthropic)

18:00 – 20:00
Evening reception

Keynotes, demos, and conversations with the teams behind Claude. Recorded at Code w/ Claude 2026 Tokyo and ready to replay.