Over the last year, capabilities that used to require heavy scaffolding have moved into the model: reliable tool use, context management, writing and running code, computer use, and more. This session walks through these capabilities, shows what changed between model generations, and demonstrates how they compose into agents that finish work instead of just starting it.

Demos and office hours run all day. Drop by for a demo between sessions; sign up in advance for office hours. All times are in Japan Standard Time (JST).

A note on language: sessions run primarily in English, with some in Japanese (marked on the agenda). Live simultaneous interpretation is available in both directions throughout the event. Office hours are held in English.

08:00 – 09:00
Check-in and breakfast

09:00 – 10:00
Opening keynote · (Main stage) · Angela Jiang, Anthropic; Cat Wu, Anthropic; Dianne Penn, Anthropic; Katelyn Lesse, Anthropic

10:00 – 10:30
Morning break

10:30 – 11:00
What's new in Claude Code · (Main stage) · Charmaine Lee, Anthropic
Memory and dreaming for self-learning agents · (Breakout stage) · Mahesh Murag, Anthropic

10:30 – 11:15
Picking the right model · (Workshop) · Rodrigo Olivares, Anthropic

11:15 – 11:45
The expanding toolkit · (Breakout stage) · Jake Dejno, Anthropic

11:30 – 12:15
Beyond the basics with Claude Code · (Workshop) · Sosuke Suzuki, Anthropic

12:00 – 12:30
How to get to production faster with Claude Managed Agents · (Main stage) · Jess Yan, Anthropic; Michael Cohen, Anthropic; Yusuke Kaji, Rakuten Group, Inc.
From "AI-assisted" to "AI-delegated": Redesigning the development process to standardize AI across the org · (Breakout stage // presented in Japanese) · Kohei Noguchi, CyberAgent, Inc. / MG-DX Inc.

12:30 – 14:00
Lunch

12:30 – 13:15
Stop babysitting your agents · (Workshop) · Sid Bidasaria, Anthropic

13:30 – 14:15
AI with Claude on AWS: From code to orchestration · (Workshop // presented in Japanese) · Kazuya Iwami, AWS

13:50 – 14:20
Rakuten's AI-nization: Autonomy × empowerment · (Main stage // presented in Japanese) · Yusuke Kaji, Rakuten Group, Inc.
The thinking lever · (Breakout stage) · Donny Greenberg, Anthropic

14:30 – 15:15

14:35 – 15:05
Building an AI-native engineering organization at Mizuho · (Main stage // presented in Japanese) · Kentaro Someya, Mizuho Financial Group, Inc.; Tatsuto Fujii, Mizuho Financial Group, Inc.
Running an AI-native engineering org · (Breakout stage) · Fiona Fung, Anthropic

15:20 – 15:50
The capability curve · (Main stage) · Theo Chu, Anthropic
Rebuilding SaaS for AI: Where the done-for-you experience finally began · (Breakout stage // presented in Japanese) · Ryu Yokoji, freee K.K.

15:30 – 16:15
Build AI agents using Claude in Microsoft Foundry · (Workshop // presented in Japanese) · Madoka Chiyoda, Microsoft; Nobu Tanahashi, Microsoft

16:05 – 16:35
How NRI picks models with business-task benchmarks: A continuous eval loop for enterprise adoption · (Main stage // presented in Japanese) · Yuki Kitamura, Nomura Research Institute, Ltd.
Building with Claude on Google Cloud · (Breakout stage // presented in Japanese) · Ivan Nardini, Google Cloud; Kaz Sato, Google Cloud

16:30 – 17:15
Build a proactive agent workflow with Claude Code · (Workshop) · Ash Prabaker, Anthropic; Christian Ryan, Anthropic

16:50 – 17:20
Getting more out of the Claude Platform · (Main stage) · Brad Abrams, Anthropic; Rod Howarth, Anthropic
Toward human-on-the-loop: How Mercari is transforming our software development into AI-native · (Breakout stage // presented in Japanese) · Yu Nakai, Mercari, Inc.

17:30 – 18:15
The prompting playbook · (Workshop) · Hannah Moran, Anthropic

17:35 – 18:05
The democratization of software development, and the future of the Japanese community · (Main stage // presented in Japanese) · Junichiro Tsuji, Anthropic

18:00 – 20:00
Evening reception

Keynotes, demos, and conversations with the teams behind Claude. Recorded at Code w/ Claude 2026 Tokyo and ready to replay.

The expanding toolkit | Session | Code w/ Claude 2026