How to apply core prompting principles to agentic systems that plan, act, and adapt.

Demos and office hours run all day. Drop by for a demo between sessions; sign up in advance for office hours. All times are in Japan Standard Time (JST).

A note on language: sessions run primarily in English, with some in Japanese (marked on the agenda). Live simultaneous interpretation is available in both directions throughout the event. Office hours are held in English.

08:00 – 09:00
Check-in and breakfast
09:00 – 10:00
Opening keynote · (Main stage) · Angela Jiang (Anthropic), Cat Wu (Anthropic), Dianne Penn (Anthropic), Katelyn Lesse (Anthropic)
10:00 – 10:30
Morning break
10:30 – 11:00
What's new in Claude Code · (Main stage) · Charmaine Lee (Anthropic)
Memory and dreaming for self-learning agents · (Breakout stage) · Mahesh Murag (Anthropic)
10:30 – 11:15
Picking the right model · (Workshop) · Rodrigo Olivares (Anthropic)
11:15 – 11:45
The expanding toolkit · (Breakout stage) · Jake Dejno (Anthropic)
11:30 – 12:15
Beyond the basics with Claude Code · (Workshop) · Sosuke Suzuki (Anthropic)
12:00 – 12:30
How to get to production faster with Claude Managed Agents · (Main stage) · Jess Yan (Anthropic), Michael Cohen (Anthropic), Yusuke Kaji (Rakuten Group, Inc.)
From "AI-assisted" to "AI-delegated": Redesigning the development process to standardize AI across the org · (Breakout stage // presented in Japanese) · Kohei Noguchi (CyberAgent, Inc. / MG-DX Inc.)
12:30 – 14:00
Lunch
12:30 – 13:15
Stop babysitting your agents · (Workshop) · Sid Bidasaria (Anthropic)
13:30 – 14:15
AI with Claude on AWS: From code to orchestration · (Workshop // presented in Japanese) · Kazuya Iwami (AWS)
13:50 – 14:20
Rakuten's AI-nization: Autonomy × empowerment · (Main stage // presented in Japanese) · Yusuke Kaji (Rakuten Group, Inc.)
The thinking lever · (Breakout stage) · Donny Greenberg (Anthropic)
14:30 – 15:15
14:35 – 15:05
Building an AI-native engineering organization at Mizuho · (Main stage // presented in Japanese) · Kentaro Someya (Mizuho Financial Group, Inc.), Tatsuto Fujii (Mizuho Financial Group, Inc.)
Running an AI-native engineering org · (Breakout stage) · Fiona Fung (Anthropic)
15:20 – 15:50
The capability curve · (Main stage) · Theo Chu (Anthropic)
Rebuilding SaaS for AI: Where the done-for-you experience finally began · (Breakout stage // presented in Japanese) · Ryu Yokoji (freee K.K.)
15:30 – 16:15
Build AI agents using Claude in Microsoft Foundry · (Workshop // presented in Japanese) · Madoka Chiyoda (Microsoft), Nobu Tanahashi (Microsoft)
16:05 – 16:35
How NRI picks models with business-task benchmarks: A continuous eval loop for enterprise adoption · (Main stage // presented in Japanese) · Yuki Kitamura (Nomura Research Institute, Ltd.)
Building with Claude on Google Cloud · (Breakout stage // presented in Japanese) · Ivan Nardini (Google Cloud), Kaz Sato (Google Cloud)
16:30 – 17:15
Build a proactive agent workflow with Claude Code · (Workshop) · Ash Prabaker (Anthropic), Christian Ryan (Anthropic)
16:50 – 17:20
Getting more out of the Claude Platform · (Main stage) · Brad Abrams (Anthropic), Rod Howarth (Anthropic)
Toward human-on-the-loop: How Mercari is transforming our software development into AI-native · (Breakout stage // presented in Japanese) · Yu Nakai (Mercari, Inc.)
17:30 – 18:15
The prompting playbook · (Workshop) · Hannah Moran (Anthropic)
17:35 – 18:05
The democratization of software development, and the future of the Japanese community · (Main stage // presented in Japanese) · Junichiro Tsuji (Anthropic)
18:00 – 20:00
Evening reception

Keynotes, demos, and conversations with the teams behind Claude. Recorded at Code w/ Claude 2026 Tokyo and ready to replay.

The prompting playbook | Session | Code w/ Claude 2026