Adaptive thinking and effort controls give developers a new decision: how much should Claude reason for a given task? This session covers thinking budgets, effort levels, and the cost, latency, and quality tradeoffs involved.
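
One way to picture that decision is as a constrained choice: pick the cheapest effort level that still meets a quality floor and a latency limit. The following is a minimal sketch under that assumption, not the method presented in the session and not a Claude API call. The names `EffortProfile` and `choose_effort`, the level labels, and every number are hypothetical placeholders for values you would measure on your own tasks.

```python
from dataclasses import dataclass
from typing import Optional, Sequence


@dataclass(frozen=True)
class EffortProfile:
    """Hypothetical record of how one effort level performed on a task."""

    name: str
    cost: float       # relative cost per request (assumed unit)
    latency_s: float  # typical response time in seconds
    quality: float    # evaluation pass rate between 0 and 1


def choose_effort(
    profiles: Sequence[EffortProfile],
    min_quality: float,
    max_latency_s: float,
) -> Optional[EffortProfile]:
    """Return the cheapest profile meeting both limits, or None if none does."""
    eligible = [
        p for p in profiles
        if p.quality >= min_quality and p.latency_s <= max_latency_s
    ]
    return min(eligible, key=lambda p: p.cost, default=None)


# Assumption: these labels and numbers are made up for illustration only.
PROFILES = [
    EffortProfile("low", cost=1.0, latency_s=2.0, quality=0.70),
    EffortProfile("medium", cost=2.0, latency_s=5.0, quality=0.85),
    EffortProfile("high", cost=4.0, latency_s=12.0, quality=0.92),
]

# "low" misses the quality floor and "high" exceeds the latency limit.
choice = choose_effort(PROFILES, min_quality=0.80, max_latency_s=10.0)
print(choice.name if choice else "no level fits")  # prints "medium"
```

Returning `None` when no level qualifies keeps the tradeoff visible: the caller has to relax either the quality floor or the latency limit rather than silently accept a worse result.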

Demos and office hours run all day. Drop by for a demo between sessions, and sign up in advance for office hours. All times are in Japan Standard Time (JST).

A note on language: sessions run primarily in English, with some in Japanese (marked on the agenda). Live simultaneous interpretation is available in both directions throughout the event. Office hours are held in English.

08:00 – 09:00
Check-in and breakfast

09:00 – 10:00
Opening keynote · (Main stage) · Angela Jiang, Anthropic; Cat Wu, Anthropic; Dianne Penn, Anthropic; Katelyn Lesse, Anthropic

10:00 – 10:30
Morning break

10:30 – 11:00
What's new in Claude Code · (Main stage) · Charmaine Lee, Anthropic
Memory and dreaming for self-learning agents · (Breakout stage) · Mahesh Murag, Anthropic

10:30 – 11:15
Picking the right model · (Workshop) · Rodrigo Olivares, Anthropic

11:15 – 11:45
The expanding toolkit · (Breakout stage) · Jake Dejno, Anthropic

11:30 – 12:15
Beyond the basics with Claude Code · (Workshop) · Sosuke Suzuki, Anthropic

12:00 – 12:30
How to get to production faster with Claude Managed Agents · (Main stage) · Jess Yan, Anthropic; Michael Cohen, Anthropic; Yusuke Kaji, Rakuten Group, Inc.
From "AI-assisted" to "AI-delegated": Redesigning the development process to standardize AI across the org · (Breakout stage // presented in Japanese) · Kohei Noguchi, CyberAgent, Inc. / MG-DX Inc.

12:30 – 14:00
Lunch

12:30 – 13:15
Stop babysitting your agents · (Workshop) · Sid Bidasaria, Anthropic

13:30 – 14:15
AI with Claude on AWS: From code to orchestration · (Workshop // presented in Japanese) · Kazuya Iwami, AWS

13:50 – 14:20
Rakuten's AI-nization: Autonomy × empowerment · (Main stage // presented in Japanese) · Yusuke Kaji, Rakuten Group, Inc.
The thinking lever · (Breakout stage) · Donny Greenberg, Anthropic

14:30 – 15:15

14:35 – 15:05
Building an AI-native engineering organization at Mizuho · (Main stage // presented in Japanese) · Kentaro Someya, Mizuho Financial Group, Inc.; Tatsuto Fujii, Mizuho Financial Group, Inc.
Running an AI-native engineering org · (Breakout stage) · Fiona Fung, Anthropic

15:20 – 15:50
The capability curve · (Main stage) · Theo Chu, Anthropic
Rebuilding SaaS for AI: Where the done-for-you experience finally began · (Breakout stage // presented in Japanese) · Ryu Yokoji, freee K.K.

15:30 – 16:15
Build AI agents using Claude in Microsoft Foundry · (Workshop // presented in Japanese) · Madoka Chiyoda, Microsoft; Nobu Tanahashi, Microsoft

16:05 – 16:35
How NRI picks models with business-task benchmarks: A continuous eval loop for enterprise adoption · (Main stage // presented in Japanese) · Yuki Kitamura, Nomura Research Institute, Ltd.
Building with Claude on Google Cloud · (Breakout stage // presented in Japanese) · Ivan Nardini, Google Cloud; Kaz Sato, Google Cloud

16:30 – 17:15
Build a proactive agent workflow with Claude Code · (Workshop) · Ash Prabaker, Anthropic; Christian Ryan, Anthropic

16:50 – 17:20
Getting more out of the Claude Platform · (Main stage) · Brad Abrams, Anthropic; Rod Howarth, Anthropic
Toward human-on-the-loop: How Mercari is transforming our software development into AI-native · (Breakout stage // presented in Japanese) · Yu Nakai, Mercari, Inc.

17:30 – 18:15
The prompting playbook · (Workshop) · Hannah Moran, Anthropic

17:35 – 18:05
The democratization of software development, and the future of the Japanese community · (Main stage // presented in Japanese) · Junichiro Tsuji, Anthropic

18:00 – 20:00
Evening reception

Keynotes, demos, and conversations with the teams behind Claude. Recorded at Code w/ Claude 2026 Tokyo and ready to replay.