A twenty-minute summary of what's new in Claude Code: what shipped, why we built it, and how to get started.

Demos and office hours run all day. Drop by for a demo between sessions. Sign up in advance for office hours. All times in Japan Standard Time (JST).

A note on language: sessions run primarily in English, with some in Japanese (marked on the agenda). Live simultaneous interpretation is available in both directions throughout the event. Office hours are held in English.

08:00 – 09:00
Check-in and breakfast
09:00 – 10:00
Opening keynote · (Main stage) · Angela Jiang (Anthropic), Cat Wu (Anthropic), Dianne Penn (Anthropic), Katelyn Lesse (Anthropic)
10:00 – 10:30
Morning break
10:30 – 11:00
What's new in Claude Code · (Main stage) · Charmaine Lee (Anthropic)
Memory and dreaming for self-learning agents · (Breakout stage) · Mahesh Murag (Anthropic)
10:30 – 11:15
Picking the right model · (Workshop) · Rodrigo Olivares (Anthropic)
11:15 – 11:45
The expanding toolkit · (Breakout stage) · Jake Dejno (Anthropic)
11:30 – 12:15
Beyond the basics with Claude Code · (Workshop) · Sosuke Suzuki (Anthropic)
12:00 – 12:30
How to get to production faster with Claude Managed Agents · (Main stage) · Jess Yan (Anthropic), Michael Cohen (Anthropic), Yusuke Kaji (Rakuten Group, Inc.)
From "AI-assisted" to "AI-delegated": Redesigning the development process to standardize AI across the org · (Breakout stage // presented in Japanese) · Kohei Noguchi (CyberAgent, Inc. / MG-DX Inc.)
12:30 – 14:00
Lunch
12:30 – 13:15
Stop babysitting your agents · (Workshop) · Sid Bidasaria (Anthropic)
13:30 – 14:15
AI with Claude on AWS: From code to orchestration · (Workshop // presented in Japanese) · Kazuya Iwami (AWS)
13:50 – 14:20
Rakuten's AI-nization: Autonomy × empowerment · (Main stage // presented in Japanese) · Yusuke Kaji (Rakuten Group, Inc.)
The thinking lever · (Breakout stage) · Donny Greenberg (Anthropic)
14:30 – 15:15
14:35 – 15:05
Building an AI-native engineering organization at Mizuho · (Main stage // presented in Japanese) · Kentaro Someya (Mizuho Financial Group, Inc.), Tatsuto Fujii (Mizuho Financial Group, Inc.)
Running an AI-native engineering org · (Breakout stage) · Fiona Fung (Anthropic)
15:20 – 15:50
The capability curve · (Main stage) · Theo Chu (Anthropic)
Rebuilding SaaS for AI: Where the done-for-you experience finally began · (Breakout stage // presented in Japanese) · Ryu Yokoji (freee K.K.)
15:30 – 16:15
Build AI agents using Claude in Microsoft Foundry · (Workshop // presented in Japanese) · Madoka Chiyoda (Microsoft), Nobu Tanahashi (Microsoft)
16:05 – 16:35
How NRI picks models with business-task benchmarks: A continuous eval loop for enterprise adoption · (Main stage // presented in Japanese) · Yuki Kitamura (Nomura Research Institute, Ltd.)
Building with Claude on Google Cloud · (Breakout stage // presented in Japanese) · Ivan Nardini (Google Cloud), Kaz Sato (Google Cloud)
16:30 – 17:15
Build a proactive agent workflow with Claude Code · (Workshop) · Ash Prabaker (Anthropic), Christian Ryan (Anthropic)
16:50 – 17:20
Getting more out of the Claude Platform · (Main stage) · Brad Abrams (Anthropic), Rod Howarth (Anthropic)
Toward human-on-the-loop: How Mercari is transforming our software development into AI-native · (Breakout stage // presented in Japanese) · Yu Nakai (Mercari, Inc.)
17:30 – 18:15
The prompting playbook · (Workshop) · Hannah Moran (Anthropic)
17:35 – 18:05
The democratization of software development, and the future of the Japanese community · (Main stage // presented in Japanese) · Junichiro Tsuji (Anthropic)
18:00 – 20:00
Evening reception

Keynotes, demos, and conversations with the teams behind Claude. Recorded at Code w/ Claude 2026 Tokyo and ready to replay.

What's new in Claude Code | Session | Code w/ Claude 2026